---
name: cease-desist
description: >
  Draft a cease-and-desist letter (send mode) or triage one you received
  (receive mode). Use when asserting your rights against an infringer with a
  demand letter calibrated to your enforcement posture, or when an incoming
  C&D needs triage into a structured options memo with a recommendation.
argument-hint: "<--send | --receive> [context, counterparty, or path to incoming letter]"
---

# /cease-desist

Two modes. Pick one:

- `/ip-legal:cease-desist --send` — draft a cease-and-desist letter calibrated to your enforcement posture. Loud gate runs before delivery.
- `/ip-legal:cease-desist --receive` — triage a C&D someone sent you. Produces an options memo with a recommendation.

## Instructions

1. **Read the practice profile.** Load `~/.claude/plugins/config/claude-for-legal/ip-legal/CLAUDE.md`. If it contains `[PLACEHOLDER]` markers or does not exist, stop and say: "This plugin needs setup before it can give you useful output. Run `/ip-legal:cold-start-interview` — the C&D skill depends on your enforcement posture, approval matrix, and practice-area mix, none of which are configured yet."

2. **Check matter workspaces.** Per `## Matter workspaces`: if `Enabled` is `✗`, skip — skills use practice-level context. If enabled and there is no active matter, ask: "Which matter is this for? Run `/ip-legal:matter-workspace switch <slug>` or say `practice-level`."

3. **Dispatch on `$ARGUMENTS`:**
   - If `--send` is present: run send mode (below). Walk through identify-the-right, identify-the-conduct, identify-the-relationship, identify-the-demand, calibrate-to-posture, draft, and the pre-delivery gate.
   - If `--receive` is present: run receive mode (below). Ask for the incoming letter (path or pasted text), then assess, identify exposure, present options, and write the triage memo.
   - If neither flag is present: ask once — "Are we sending a cease-and-desist (you're asserting) or triaging one we received (you're defending)?" — and then dispatch.

4. **Respect the gate.** In send mode, the loud gate runs before the draft is shown in-chat or written to disk. Do not skip it.

5. **Respect the approval matrix.** Pull the approver for the C&D row from `## Enforcement posture → Approval matrix`, and pull the automatic escalations. Surface both prominently in the gate; do not bury them.

6. **Hand off where appropriate.** In receive mode, if the recommendation is to respond firmly, offer to chain into `/ip-legal:cease-desist --send` pre-populated with the response context. If the recommendation is to pre-empt with a declaratory judgment (DJ) action or a Trademark Trial and Appeal Board (TTAB) cancellation, escalate to outside counsel per the practice profile's IP litigation row. Do not draft.
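
Steps 1 and 3 can be read as a small decision function. This is a minimal sketch of the ordering only, not plugin code: the name `dispatch` and its return labels are hypothetical.

```python
from typing import Optional

MODE_FLAGS = ("--send", "--receive")


def dispatch(profile_text: Optional[str], arguments: str) -> tuple[str, str]:
    """Hypothetical helper: return (next_action, remaining_context)."""
    # Step 1: a missing or unconfigured profile stops everything.
    if profile_text is None or "[PLACEHOLDER]" in profile_text:
        return "needs-setup", ""

    tokens = arguments.split()
    context = " ".join(t for t in tokens if t not in MODE_FLAGS)

    # Step 3: run the mode whose flag is present; neither flag means ask once.
    for flag in MODE_FLAGS:
        if flag in tokens:
            return flag.lstrip("-"), context
    return "ask-mode", context
```

The setup check comes first, so a valid flag never bypasses an unconfigured profile.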

## Examples

```
/ip-legal:cease-desist --send
/ip-legal:cease-desist --receive ~/Downloads/incoming-cd-acme.pdf
/ip-legal:cease-desist
```

## Notes

- The outgoing C&D does not carry the work-product header. The internal draft, the pre-send brief, and the triage memo do.
- Trademark rights are territorial; the draft assumes the jurisdictions declared in your practice profile's `Registered in:` footprint. If the conduct or counterparty is somewhere else, flag before drafting.
- Every `[CITE:___]` is unverified until a citator run. Source attribution tags stay on the draft.
- Non-lawyer users get a one-page brief for the attorney conversation before the gate clears.

---

## Purpose

A cease-and-desist letter asserts a legal right and demands that someone stop doing something. It is one of the most consequential letters an IP practice sends or receives. Sending one is a first step toward litigation: the recipient may be able to file a declaratory judgment action in a forum of its choosing (subject to jurisdiction and venue), and overbroad or bad-faith assertions can be used against the sender. Receiving one starts a clock and forces a decision. This skill handles both sides with the guardrails the decision deserves.

Two modes:

- `--send` — you are asserting. Draft a C&D calibrated to the posture, gate before delivery.
- `--receive` — you are defending. Triage the incoming letter, produce an options memo, route to matter creation if warranted.

If the user does not pass a flag, ask once: "Are we sending a cease-and-desist (you're asserting) or triaging one we received (you're defending)?"

> **External deliverable (send mode):** the drafted C&D is sent to the counterparty. Do NOT include the `PRIVILEGED & CONFIDENTIAL — ATTORNEY WORK PRODUCT` header on the outgoing letter. Internal drafts, pre-send briefs, and triage memos keep the header per plugin config `## Outputs`.

## Jurisdiction assumption

Trademark rights are territorial: a US registration confers no rights outside the US. Copyright protection extends across Berne Convention member states, but enforcement is jurisdiction-specific, and statutory remedies (including US statutory damages under 17 U.S.C. §504) turn on local law. This skill assumes the jurisdiction declared in the matter or in the practice profile's `Registered in:` footprint. If the infringing conduct, counterparty, or forum is somewhere else, flag it, because the draft may not apply as written.

## Load context

- `~/.claude/plugins/config/claude-for-legal/ip-legal/CLAUDE.md` → `## Enforcement posture` (posture, C&D triggers, soft-letter criteria, approval matrix, automatic escalations), `## IP practice profile` (practice area mix, registered jurisdictions, outside counsel roster), `## Outputs` (work-product header, role), `## Who's using this` (role — lawyer vs. non-lawyer)
- Any C&D template or enforcement playbook referenced in the practice profile's seed documents — read it, match the structure
- **Matter context.** Check `## Matter workspaces` in the practice-level CLAUDE.md. If `Enabled` is `✗` (the default for in-house users), skip matter machinery — skills use practice-level context. If enabled and there is no active matter, ask: "Which matter is this for? Run `/ip-legal:matter-workspace switch <slug>` or say `practice-level`." Load the active matter's `matter.md` for matter-specific overrides (e.g., posture override, approver override). Write outputs to the matter folder at `~/.claude/plugins/config/claude-for-legal/ip-legal/matters/<matter-slug>/`. Never read another matter's files unless `Cross-matter context` is `on`.
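
The matter-context rules above reduce to two checks: where outputs go, and which matter files may be read. A minimal sketch follows. The function names are hypothetical.

```python
from pathlib import PurePosixPath
from typing import Optional

PLUGIN_ROOT = PurePosixPath("~/.claude/plugins/config/claude-for-legal/ip-legal")


def output_root(enabled: bool, active_matter: Optional[str]) -> Optional[PurePosixPath]:
    """Hypothetical helper: path prefix for outputs, or None if we must ask."""
    # Practice level: no matter folder, e.g. cease-desist/<slug>/draft-v<N>.docx.
    if not enabled or active_matter == "practice-level":
        return PurePosixPath()
    if active_matter is None:
        return None  # enabled but no active matter: ask which matter this is for
    return PLUGIN_ROOT / "matters" / active_matter


def may_read(target_matter: str, active_matter: str, cross_matter_on: bool) -> bool:
    """Hypothetical helper: other matters are off limits unless the setting is on."""
    return target_matter == active_matter or cross_matter_on
```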

## Send mode — drafting the C&D

### Step 1: Identify the right

Ask, in one batch:

> Which IP right are we asserting?
>
> - **Trademark** — is it registered? Where (USPTO, EUIPO, UKIPO, national)? Reg number and class(es)? Or common-law-only (first-use date, geographic scope)?
> - **Copyright** — is it registered? Title, registration number, date? Or unregistered (note: US suits require registration for filed claims; statutory damages and fees require pre-infringement registration)?
> - **Both** — identify each.

Record each right. Registered rights get cited by number. Common-law rights get the first-use evidence paragraph. Unregistered copyrights get a flag: "We may not be able to file suit on an unregistered US copyright without registering first — `[SME VERIFY]` before the letter threatens litigation."
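
The copyright registration dates decide whether the letter can credibly threaten statutory damages and fees. The sketch below applies the general 17 U.S.C. §412 timing rule (registered before the infringement began, or within three months of first publication). It ignores the statute's exceptions, the function names and labels are hypothetical, and every result still needs `[SME VERIFY]`.

```python
import calendar
from datetime import date
from typing import Optional


def add_months(d: date, months: int) -> date:
    """Shift a date by whole months, clamping to the last day of the month."""
    index = d.month - 1 + months
    year, month = d.year + index // 12, index % 12 + 1
    return date(year, month, min(d.day, calendar.monthrange(year, month)[1]))


def registration_timing(
    registered: Optional[date],       # effective date of registration
    infringement_start: date,
    first_published: Optional[date],  # None for an unpublished work
) -> str:
    """Hypothetical first-pass flag; exceptions to section 412 are not modeled."""
    if registered is None:
        return "unregistered"
    if registered <= infringement_start:
        return "timely"
    # The grace period only helps when infringement began after publication.
    # Assumption: same-day edge cases count in the owner's favor; verify them.
    if (
        first_published is not None
        and first_published <= infringement_start
        and registered <= add_months(first_published, 3)
    ):
        return "timely (grace period)"
    return "late"
```

A `late` or `unregistered` result suggests the consequence language should not lean on statutory damages or fees until counsel confirms the dates.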

### Step 2: Identify the conduct

> Describe the infringing conduct in specifics, not adjectives:
>
> - **Who** is doing it — entity name, individual, platform handle?
> - **What** — the accused mark, the accused copy, the accused product? Attach or describe samples.
> - **Where** — website URL, marketplace listing, physical retail, social media?
> - **Since when** — date first observed, date of the earliest use you can document?
> - **Evidence** — screenshots, receipts, watch-service hit, customer confusion reports?

State the facts specifically. "You sold product X on [URL] bearing the mark [Y] on [date]" beats "You have been infringing our rights." Adjectives signal a thin record.

### Step 3: Identify the relationship

> What's the relationship between us and the recipient?
>
> - **Competitor** (direct or adjacent) — standard posture applies
> - **Reseller / channel partner** — tone adjusts; consider the soft-letter path
> - **Former licensee / ex-employee / former partner** — contract provisions likely apply; cite them
> - **Stranger / random infringer** — standard
> - **Current customer / partner** — automatic escalation per practice profile; flag before drafting

This changes tone, approver, and whether to draft at all without escalation.

### Step 4: Identify the demand

> What does the client actually want?
>
> - **Stop** — cease the infringing use
> - **Account** — report sales, profits, volumes (for damages baseline)
> - **Destroy** — destroy or recall infringing inventory
> - **Damages** — monetary settlement
> - **Transfer / assign** — transfer the domain, hand over the account, assign the accused mark or copyright
> - **Public correction** — takedown of offending content, public statement
> - **Confirm in writing** — compliance undertaking by a date

Pick only the remedies the client actually wants. The demand must be proportionate to the harm, because an overbroad demand can be cited as evidence of bad faith if the matter is ever litigated.

**Channel-takedown parallel path (marketplace infringement).** If the accused conduct is on a marketplace (Amazon, Etsy, eBay, Alibaba, TikTok Shop, AliExpress, Walmart Marketplace, Shopify-hosted storefronts), flag the platform's brand-protection / IP-infringement reporting path as a faster, cheaper parallel track that does not require a C&D or litigation:

- **Amazon Brand Registry** (trademark and copyright takedown, counterfeit removal)
- **Etsy IP Infringement reporting** (trademark / copyright / patent forms)
- **eBay VeRO** (Verified Rights Owner program)
- **Alibaba IPP** (IP Protection Platform)
- **TikTok Shop IP Protection**
- **Shopify DMCA / trademark reporting**

A marketplace takedown often resolves in days, while a C&D gives the infringer time to sell through inventory during negotiation. The two paths are not mutually exclusive. Recommend pursuing both when the conduct is marketplace-based, with the C&D covering off-platform conduct (direct-to-consumer site, wholesale, social, physical retail) that the platform report cannot reach. Note in the pre-send brief whether the platform report has been filed, is queued, or was declined (and why).
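
One way to sort the evidence URLs from Step 2 into the two tracks is a hostname check. This is a rough sketch: the hostname labels and the `split_conduct` helper are assumptions, TikTok Shop is left out because a single label cannot separate it from ordinary TikTok posts, and Shopify stores on custom domains will not be detected.

```python
from urllib.parse import urlparse

# Assumption: one hostname label is enough to identify each marketplace.
CHANNELS = {
    "amazon": "Amazon Brand Registry",
    "etsy": "Etsy IP Infringement reporting",
    "ebay": "eBay VeRO",
    "alibaba": "Alibaba IPP",
    "myshopify": "Shopify DMCA / trademark reporting",
}


def split_conduct(urls: list[str]) -> tuple[dict[str, list[str]], list[str]]:
    """Hypothetical helper: (URLs grouped by platform report, URLs for the C&D)."""
    platform: dict[str, list[str]] = {}
    off_platform: list[str] = []
    for url in urls:
        labels = (urlparse(url).hostname or "").split(".")
        channel = next((CHANNELS[label] for label in labels if label in CHANNELS), None)
        if channel is None:
            off_platform.append(url)  # unrecognized host: review by hand
        else:
            platform.setdefault(channel, []).append(url)
    return platform, off_platform
```

An empty platform group, once checked by hand, corresponds to "Not applicable" for the parallel-path status in the gate.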

### Step 5: Calibrate to posture

Read `## Enforcement posture` → `Default posture:` and apply:

- **Aggressive** — firm letter, short deadline (often 7–14 days), explicit consequence language (litigation, statutory damages, fees, injunctive relief), no settlement softening
- **Measured** — firm but professional, standard deadline (14–30 days), consequences noted without theatrics, openness to discussion if they respond
- **Conservative** — soft letter framing, longer deadline or no hard deadline, "we'd like to discuss" opening, consequence language muted or absent

Also read `When we send a C&D`, `When we send a soft letter first`, and `When we just file`. If the facts suggest this should be a soft letter or a direct filing per the practice profile, flag it before drafting: "Per your enforcement posture, this pattern matches [soft letter / filing]. Do you still want a C&D, or would you prefer [alternative]?"

Matter-level overrides in `matter.md` beat the practice default.
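
The override rule and the deadline ranges above combine into a calendar window for the letter. A minimal sketch, counting calendar days from the send date and returning no window for the conservative posture, which gets a longer deadline or no hard deadline; `deadline_window` is a hypothetical name.

```python
from datetime import date, timedelta
from typing import Optional

# Ranges from Step 5. Conservative: longer deadline or no hard deadline, no set range.
DEADLINE_DAYS = {"aggressive": (7, 14), "measured": (14, 30), "conservative": None}


def deadline_window(
    sent: date, practice_default: str, matter_override: Optional[str] = None
) -> tuple[str, Optional[tuple[date, date]]]:
    """Hypothetical helper: (effective posture, earliest and latest deadline)."""
    posture = (matter_override or practice_default).lower()  # matter.md wins
    days = DEADLINE_DAYS[posture]
    if days is None:
        return posture, None
    shortest, longest = days
    return posture, (sent + timedelta(days=shortest), sent + timedelta(days=longest))
```

For a letter sent on 2025-03-03 with a measured default and an aggressive matter override, the window runs from 2025-03-10 to 2025-03-17.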

### Step 5.5: Counterparty diligence — REQUIRED PRECONDITION

**Before drafting, run counterparty diligence and present the results to the user.** This is not conditional on whether the counterparty looks big. Every C&D carries DJ, fee-shifting, and bad-faith exposure, and the size of that exposure depends on *who* the recipient is. The skill does not draft a C&D until the user has seen the diligence and confirmed they still want to pick this fight.

Collect and present — in one block, for user sign-off — the following:

- **Legal entity** — exact corporate name, state/country of formation, registered agent, any `d/b/a` aliases. USPTO / EUIPO ownership records; state Secretary of State business search; public company filings if any. Flag `[SME VERIFY]` if the source is unconfirmed.
- **Size and resources** — approximate headcount, revenue band if publicly known, funding if a startup, parent company if a subsidiary. Public sources (LinkedIn headcount, press, Crunchbase, SEC filings). Flag honestly if size can't be determined.
- **IP portfolio** — do they hold registered marks, patents, or copyrights in adjacent classes? A counterparty with its own IP portfolio is more likely to (a) understand the posture, (b) counter-assert, and (c) file DJ. USPTO TESS / TSDR quick search on the accused entity and affiliates.
- **Litigation history** — PACER / Court Listener quick pass for prior IP litigation as plaintiff or defendant. A repeat litigant or DJ-happy counterparty changes the calculus. Flag any prior C&D campaigns in the industry.
- **Counsel** — do they have known outside IP counsel? Firm, lead partner if identifiable from prior filings. "No counsel on file" is itself a data point.
- **DJ-plaintiff risk posture** — given size, IP portfolio, litigation history, counsel, and forum: is this a counterparty likely to welcome a C&D as an invitation to file DJ in a forum of their choosing? Flag high / medium / low with a one-sentence reason.
- **Relationship risk** — are we a customer of theirs, do we share investors, are they a potential acquirer or partner? "Not a customer" confirmation pulled from the practice profile; anything else flagged.

Present this as a short memo in-chat BEFORE the draft:

```
## Counterparty diligence — [Entity Name]

- **Entity:** [name, state of formation, parent if any]
- **Size:** [headcount band, revenue band, funding stage] — [source, `[SME VERIFY]` where applicable]
- **IP portfolio:** [registered marks / patents / copyrights in adjacent classes — or "none found"]
- **Litigation history:** [prior IP cases as plaintiff or defendant — or "none found in quick pass"]
- **Counsel:** [known outside IP counsel — or "none identified"]
- **DJ-plaintiff risk:** [high / medium / low — reasoning]
- **Relationship risk:** [any customer / investor / partner / acquirer overlap — or "none identified"]

**Automatic escalations this triggers** (per practice profile `## Enforcement posture` → Automatic escalations):
- [list each trigger that this diligence surfaces]

**Confirm before I draft:**
- Do you want to proceed with a C&D against this counterparty, given the diligence above?
- Any of the automatic escalations applicable? If yes, the approver named in the profile signs off before drafting, not after.
```

**Do not proceed to Step 6 (Draft) until the user has engaged with the diligence block.** A blank "ok" is worse than no confirmation — push back: "Before I draft — anything in the diligence that changes the calculus? Size, prior litigation, their counsel, relationship?"

If diligence surfaces anything on the practice profile's automatic-escalation list (customer, bigger counterparty, patent matter, press-attracting, etc.), route it to the approver named in the profile. Do not draft until that approver has signed off on going forward.

If critical diligence items cannot be answered (e.g., entity cannot be confirmed, size is unknown and the counterparty is not on any public register), say so and flag: "I can't confirm [entity / size / counsel] from available sources. Do you have this, or should we pause until a paralegal or OC runs the confirmation?"
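
The three stop conditions in this step can be sketched as one precondition check. The field names and the check order are the sketch's own; judging real engagement takes more than a word list.

```python
CRITICAL_ITEMS = ("entity", "size", "counsel")
# A blank "ok" does not count as engaging with the diligence.
BARE_REPLIES = {"", "ok"}


def diligence_next_step(
    diligence: dict[str, str],
    escalations: list[str],
    approver_signed_off: bool,
    user_reply: str,
) -> str:
    """Hypothetical helper: what happens before Step 6."""
    # "none identified" is an answer; an absent or empty value is not.
    missing = [item for item in CRITICAL_ITEMS if not diligence.get(item)]
    if missing:
        return "flag and ask: cannot confirm " + ", ".join(missing)
    if escalations and not approver_signed_off:
        return "route to approver"
    if user_reply.strip().lower().rstrip(".!") in BARE_REPLIES:
        return "push back"
    return "draft"
```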

### Step 6: Draft

Draft structure:

1. **Sender / letterhead and date**
2. **Recipient block**
3. **Re: line** — concise, does not reveal privileged strategy. `Re: Unauthorized use of [MARK] (US Reg. No. [•])`
4. **Opening** — identify the sender, the right, the registration (if any), and the fact of the letter
5. **The right** — trademark: reg number, class, first-use date, registration status; copyright: registration number, title, year, work description; common-law: first-use date, geographic scope, evidence of acquired distinctiveness
6. **The infringing conduct** — specific: who, what, where, when, evidence
7. **The legal basis** — `[CITE: Lanham Act §32 / §43(a) / 17 U.S.C. §501 / state UCL / contract §]` as applicable
8. **The demand** — numbered, specific, proportionate
9. **The deadline** — calendar date, method of confirmation
10. **Consequences of non-compliance** — calibrated to posture
11. **Preservation demand** — documents, communications, metadata related to the accused conduct
12. **Reservation of rights** — "without waiver of any claims or remedies, whether at law or in equity"
13. **Signature block** — approver per practice profile

**Drafting rules:**

- **Specificity over adjectives.** Dates, URLs, reg numbers, samples. Adjectives are a draftsperson's tell that the facts are thin.
- **No overbroad assertions.** If the mark is registered in one class and the accused use is in a different class, say so — don't pretend the registration covers both. Overbroad C&Ds are evidence of bad faith and can support §43(a)(1)(B) or Rule 11 exposure.
- **Citations as placeholders unless verified.** `[CITE: Lanham Act §32, 15 U.S.C. §1114]` stays as a placeholder unless the user provided the cite or a research tool returned it. Tag every citation with source — `[Westlaw]`, `[user provided]`, `[model knowledge — verify]`, `[web search — verify]`. Never strip the tags.
- **Consequence language matches posture.** Aggressive → specific relief threatened (injunction, statutory damages under 15 U.S.C. §1117 / 17 U.S.C. §504, attorneys' fees). Measured → "we reserve all rights." Conservative → "we'd like to discuss before considering further steps."
- **Jurisdiction-specific hooks** — if US, watch for Anti-Cybersquatting (15 U.S.C. §1125(d)) for domain matters, §43(a) for unregistered marks, §504(c) for pre-registration timing. Non-US: flag the forum and note the draft may need foreign associate review.
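
The citation-tagging rule lends itself to a mechanical check. This sketch assumes each source tag sits directly after its `[CITE: ...]` bracket, which the skill does not mandate, and it only sees bracketed cites; `untagged_cites` is a hypothetical name. The tag list comes from this step and Step 8.

```python
import re

CITE = re.compile(r"\[CITE:[^\]]*\]")
# \u2014 is the dash used inside the two "verify" tags.
SOURCE_TAG = re.compile(
    r"\s*\[(?:Westlaw|CourtListener|Descrybe|user provided"
    r"|(?:model knowledge|web search) \u2014 verify)\]"
)


def untagged_cites(draft: str) -> list[str]:
    """Hypothetical lint: return [CITE: ...] brackets with no source tag after them."""
    # Assumption: the tag immediately follows the cite it describes.
    return [
        match.group(0)
        for match in CITE.finditer(draft)
        if not SOURCE_TAG.match(draft, match.end())
    ]
```

An empty result means every bracketed cite carries a tag. It says nothing about whether the cite is good law.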

### Step 7: The loud gate before delivery

Before presenting the draft in-chat or writing the .docx, display this gate verbatim. **The user must engage with it**; a bare acknowledgment is worse than no gate.

```
┌─────────────────────────────────────────────────────────────┐
│  BEFORE THIS DRAFT GOES ANYWHERE                            │
├─────────────────────────────────────────────────────────────┤
│                                                             │
│  This is a draft for attorney review — not a letter to      │
│  send. Sending a cease-and-desist letter is an assertion    │
│  of legal rights with real consequences:                    │
│                                                             │
│  • It can trigger a declaratory judgment action in a        │
│    jurisdiction of the recipient's choosing. A well-funded  │
│    recipient can use a C&D as an invitation to pick a       │
│    hostile forum.                                           │
│                                                             │
│  • Overbroad or bad-faith assertions can be used against    │
│    the sender — §43(a)(1)(B) claims, Rule 11 sanctions,     │
│    attorneys' fees under the Lanham Act / Copyright Act.    │
│                                                             │
│  • It starts a dispute that may not settle cheaply.         │
│                                                             │
│  Confirm before the letter leaves:                          │
│                                                             │
│    1. The rights asserted are valid — registered (pulled    │
│       from the register, not assumed) or solidly common     │
│       law with evidence of acquired distinctiveness.        │
│    2. The claim is colorable — a reasonable practitioner    │
│       would make it on these facts.                         │
│    3. The demand is proportionate — we are asking for       │
│       relief the conduct warrants, not everything.          │
│    4. Whoever has authority to start a fight has approved.  │
│    5. Counterparty diligence (Step 5.5) was presented       │
│       and confirmed — entity, size, IP portfolio, prior     │
│       litigation, counsel, DJ-plaintiff risk, and           │
│       relationship risk. Not conditional. Required.         │
│                                                             │
│  Approver per your practice profile: [approver name/role    │
│  from Enforcement posture → Approval matrix → C&D row]      │
│                                                             │
│  Automatic escalations that apply here: [list any from the  │
│  practice profile that this matter triggers — customer,     │
│  bigger counterparty, patent, press-attracting, etc. —      │
│  surfaced in Step 5.5 diligence]                            │
│                                                             │
│  Parallel-path status (marketplace conduct): [filed /       │
│  queued / declined — from Step 4. "Not applicable" if       │
│  conduct is not on a marketplace.]                          │
│                                                             │
└─────────────────────────────────────────────────────────────┘
```

If the user is a non-lawyer (per `## Who's using this`), add:

> Sending a C&D has legal consequences that go beyond the recipient's response — it is an affirmative assertion of rights that can be held against you. Have you reviewed this with an attorney? If not, here's a brief to bring to them: [generate a 1-page summary: parties, rights asserted, infringing conduct, demand, posture, risks flagged above, what could go wrong, specific questions for the attorney].
>
> If you need to find a licensed attorney, solicitor, barrister, or other authorised legal professional in your jurisdiction: your professional regulator's referral service is the fastest starting point (state bar in the US, SRA/Bar Standards Board in England & Wales, Law Society in Scotland/NI/Ireland/Canada/Australia, or your jurisdiction's equivalent). The ABA IP section and state IP associations (US), CIPA/ITMA (UK), and equivalent bodies elsewhere maintain referral rosters for trademark and copyright practitioners.

Do not write the .docx or mark the draft as ready without explicit engagement with the gate.
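
The gate's five confirmations and the non-lawyer condition can be modeled as a list of open items that must be empty before anything is written. A minimal sketch; the class, field names, and the rule that either prior attorney review or a generated brief clears the non-lawyer item are assumptions.

```python
from dataclasses import dataclass, fields


@dataclass
class GateResponse:
    """Hypothetical record of the five confirmations; all default to unconfirmed."""
    rights_valid: bool = False
    claim_colorable: bool = False
    demand_proportionate: bool = False
    approver_approved: bool = False
    diligence_confirmed: bool = False


def open_gate_items(
    response: GateResponse,
    non_lawyer: bool = False,
    attorney_reviewed: bool = False,
    brief_generated: bool = False,
) -> list[str]:
    """Return what still blocks the .docx; an empty list means the gate is clear."""
    items = [f.name for f in fields(response) if not getattr(response, f.name)]
    # Assumption: attorney review or the one-page brief satisfies this item.
    if non_lawyer and not (attorney_reviewed or brief_generated):
        items.append("attorney_brief")
    return items
```

Defaulting every field to `False` means silence never clears the gate.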

### Step 8: Output

**Primary:** `<matter-folder>/cease-desist/<slug>/draft-v<N>.docx` (or `cease-desist/<slug>/draft-v<N>.docx` at practice level). Use the `docx` skill. Letter-formatted per the draft structure above. Strip the work-product header from the outgoing letter.

**In-chat:** show the draft as plain text for review before writing the .docx. Iterate before committing to disk.

**Reviewer-facing closing note** (appended to the in-chat preview only, stripped from the .docx):

> This is a draft cease-and-desist letter for attorney review, not a letter ready to send. Sending it is an assertion of legal rights with the consequences described in the pre-delivery gate. A licensed attorney reviews, edits, and takes professional responsibility before sending. Do not send this draft unreviewed.
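
Moving from the in-chat preview to the file on disk involves picking the next `draft-v<N>.docx` name and removing the reviewer-only text. The sketch below works on plain text before it reaches the `docx` skill. The function names are hypothetical, and it assumes versions start at 1 and the header sits on its own line.

```python
import re

# \u2014 is the dash in the header; the configured header may differ by role.
HEADER = "PRIVILEGED & CONFIDENTIAL \u2014 ATTORNEY WORK PRODUCT"


def next_draft_name(existing: list[str]) -> str:
    """Hypothetical helper: one past the highest version number found."""
    matches = (re.fullmatch(r"draft-v(\d+)\.docx", name) for name in existing)
    versions = [int(m.group(1)) for m in matches if m]  # numeric, so v10 > v9
    return f"draft-v{max(versions, default=0) + 1}.docx"


def outgoing_text(preview: str, closing_note: str, header: str = HEADER) -> str:
    """Hypothetical helper: drop the closing note and any header line."""
    body = preview.replace(closing_note, "")
    # Assumption: the header occupies a line of its own.
    kept = [line for line in body.splitlines() if header not in line]
    return "\n".join(kept).strip()
```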

**Citation verification.** Every `[CITE:___]` and every cite carried from a template or provided authority is unverified until run through a citator. Before sending, verify each cite is good law on a legal research platform. Fabricated or misquoted cites in sent assertion letters are professional responsibility exposure. Preserve the source-attribution tags — `[Westlaw]`, `[CourtListener]`, `[Descrybe]`, `[user provided]`, `[model knowledge — verify]`, `[web search — verify]` — tags flagged `verify` get checked first.

**No silent supplement.** If a configured research tool returns few or no results for an authority the draft needs, report what was found and stop. Do NOT backfill from web search or model knowledge without asking. Present options — broaden the query, try a different tool, accept web search with tags, leave the placeholder — and let the user decide.
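
The two rules above (check `verify`-tagged cites first, and stop rather than backfill) might look like this. It is a sketch only: the function names are hypothetical, and the skill sets no number for "few or no results", so the caller passes the threshold.

```python
OPTIONS = (
    "broaden the query",
    "try a different tool",
    "accept web search with tags",
    "leave the placeholder",
)


def verification_order(cites: list[tuple[str, str]]) -> list[tuple[str, str]]:
    """Hypothetical helper: (cite, tag) pairs, with tags flagged 'verify' first."""
    # False sorts before True, and sorted() is stable within each group.
    return sorted(cites, key=lambda pair: "verify" not in pair[1])


def handle_research(results: list[str], minimum: int) -> dict:
    """Hypothetical helper: report thin results and hand the choice to the user."""
    if len(results) < minimum:
        return {"action": "stop", "found": results, "options": list(OPTIONS)}
    return {"action": "continue", "found": results, "options": []}
```

Every cite stays in the queue; the ordering only decides what gets checked first.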

**Post-send checklist.** After the draft is approved, write `<matter-folder>/cease-desist/<slug>/checklist.md` with: final read by approver, all `[VERIFY]` resolved, all `[CITE]` filled and verified, privilege markings stripped from the outgoing letter, approver signed, delivery method executed, proof of delivery retained, compliance deadline calendared, escalation plan if no response, matter created in `matters/` if not already.

## Receive mode — triaging the incoming C&D

### Step 1: Read the letter

Extract:

- **Sender** — entity, signer, outside counsel if any
- **Recipient** — which of our entities/people
- **Delivery method and date**
- **Asserted right** — trademark (reg number? jurisdiction?), copyright (registered? title?), both, something else
- **Alleged conduct** — their version of what we're doing
- **Legal basis** — statutes, contract provisions, theories cited
- **Demand** — what they want; is the deadline stated?
- **Threats** — what they say they'll do
- **Tone** — firm / soft / scorched-earth; counsel signature usually signals seriousness

### Step 2: Assess the assertion

Not a legal opinion — a structured read:

- **Rights validity.** Are the asserted registrations real and active? (Check USPTO TSDR, EUIPO eSearch, Copyright Office records — flag any that look dormant or not in force.) For common-law claims, what evidence do they actually cite?
- **Plausibility of confusion / similarity / infringement.** On the facts as alleged, is this a colorable claim or is it stretching? For trademark: likelihood of confusion turns on a multi-factor test that varies by circuit (e.g., *Polaroid* in the Second Circuit, *AMF v. Sleekcraft* in the Ninth; `[SME VERIFY]` the forum's test). For copyright: ownership plus copying, usually shown through access and substantial similarity. Flag where the claim looks weakest.
- **Overbreadth.** Are they demanding more than the conduct warrants? (Do they want the mark transferred when their registration would at most justify re-labeling? Do they want all sales when only one channel touched the right?) Overbroad demands weaken their leverage and may strengthen a §43(a)(1)(B) or unclean-hands counter.
- **Timing.** Laches, statute of limitations, registration timing (for US copyright statutory damages) — flag any date issues on the face of the letter.
- **Forum.** Where would they sue? Is the forum contractually fixed (unlikely when the parties have no contract)? Is there a DJ opportunity for us?

### Step 3: Assess our exposure

- **Are we actually infringing?** Honest look. What does the record show?
- **Could we stop easily?** Cost of compliance vs. cost of fight.
- **Is the sender a troll or a real claimant?** Are they a repeat plaintiff? Known to be willing to fight? Running a recent C&D campaign over comparable uses? Check public dockets if time permits.
- **What's at stake beyond this dispute?** Brand equity, customer relationships, precedent for similar inbound C&Ds.

### Step 4: Options

Present 4-5 options with tradeoffs:

**A — Comply quickly**
- When: the claim is colorable, compliance is cheap, and the fight isn't worth it
- Tradeoff: establishes a concession they may point to later; may embolden future assertions
- Next step: confirm compliance in writing (narrow), do not concede broader theory

**B — Negotiate**
- When: there's a middle-ground business deal (license, coexistence, rebranding timeline) that resolves it
- Tradeoff: commits time; requires care on settlement-communication posture (FRE 408 or state equivalent; protection attaches from substance and context, not labeling alone)
- Next step: holding letter + opening negotiation track

**C — Respond firmly (reject)**
- When: their claim is weak, overbroad, or factually wrong; we want to close this down without litigating
- Tradeoff: locks in a position; if the claim is in fact colorable, our response becomes an exhibit
- Next step: draft a response letter — consider running it through `/ip-legal:cease-desist --send` reframed as a response

**D — Ignore (and preserve)**
- When: the claim is frivolous, the sender has no apparent capacity to sue, the deadline has no legal consequence
- Tradeoff: silence can be used as non-denial in some contexts; legal hold required regardless; risk that filing follows
- Next step: issue legal hold via matter-level process; log the demand; move on

**E — Pre-empt with a DJ action or cancellation**
- When: we face real business uncertainty, the claim is weak, and we benefit from our own forum
- Tradeoff: we go on offense; budget and leadership sign-off required; now there's a lawsuit
- Next step: escalate to outside counsel per practice profile, do not draft

**F — File to cancel their mark (TTAB) or invalidate their copyright registration**
- When: their rights themselves are vulnerable and we want to take the instrument off the board
- Tradeoff: slow, expensive, public; separate from the dispute itself
- Next step: escalate to outside counsel

Recommend one with two sentences of rationale. Be specific about why.
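
The recommendation also decides whether this skill may draft anything next. The table below restates the hand-off rules as data. It is a sketch: the `Route` fields and `route` helper are hypothetical, and reading option C as the only one that chains into send mode follows the hand-off rule in the Instructions.

```python
from typing import NamedTuple


class Route(NamedTuple):
    """Hypothetical routing record for one option."""
    next_step: str
    chain_to_send: bool    # offer /ip-legal:cease-desist --send
    outside_counsel: bool  # escalate and do not draft


ROUTES = {
    "A": Route("confirm compliance in writing, narrowly", False, False),
    "B": Route("holding letter, then negotiate", False, False),
    "C": Route("draft a response letter", True, False),
    "D": Route("issue legal hold and log the demand", False, False),
    "E": Route("escalate: DJ action", False, True),
    "F": Route("escalate: cancellation or invalidation", False, True),
}


def route(recommendation: str) -> Route:
    """Look up the hand-off; an unknown letter raises KeyError rather than guessing."""
    return ROUTES[recommendation.strip().upper()]
```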

### Step 5: Deadline triage

- Their stated deadline — note it, but it doesn't legally bind us (unless a specific statute gives it teeth).
- Our internal decision deadline — typically stated deadline minus enough time to draft, review, and approve a response. Flag it on the calendar.
- Legal deadlines — statute of limitations on any underlying claim, contractual cure periods, forum-specific timelines.

Ignoring a stated deadline entirely is a choice, not a default. A filing is usually prompted by our silence rather than by the deadline date passing.
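
The internal decision deadline is a subtraction: the stated deadline minus the time needed to draft, review, and approve. A minimal sketch, assuming business days and illustrative buffers of 3, 2, and 1 days (the skill sets no numbers); `internal_deadline` is a hypothetical name. It is not a method for computing legal deadlines.

```python
from datetime import date, timedelta


def internal_deadline(
    stated: date,
    draft_days: int = 3,    # assumption: illustrative buffer
    review_days: int = 2,   # assumption: illustrative buffer
    approve_days: int = 1,  # assumption: illustrative buffer
    holidays: frozenset[date] = frozenset(),
) -> date:
    """Hypothetical helper: count business days back from the stated deadline."""
    remaining = draft_days + review_days + approve_days
    day = stated
    while remaining > 0:
        day -= timedelta(days=1)
        if day.weekday() < 5 and day not in holidays:  # Monday to Friday only
            remaining -= 1
    return day
```

With a stated deadline of Friday 2025-03-14 and the default buffers, the decision is due on Thursday 2025-03-06. A result earlier than today signals that a holding letter may be needed.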

### Step 6: Write the triage memo

Output: `<matter-folder>/cease-desist/inbound/<slug>/triage.md` (or at practice level if matter workspaces are off).

```markdown
[WORK-PRODUCT HEADER — per plugin config ## Outputs — differs by role; see `## Who's using this`]

[PRIVILEGE INHERITANCE BLOCK — pick by role and matter type; see guidance below the template]

# C&D Received — Triage

> **READ FOR TRIAGE, NOT OPINION.** This is an intake scan and options analysis — not a legal merit opinion. The assessment below is a structured read to support counsel's decision on routing and response. Every cited statute, rule, or case is flagged for SME verification; every merit call is the counsel's, not this skill's.

**Slug:** [slug]
**Received:** [YYYY-MM-DD]
**Received by:** [entity / person]
**Incoming file:** [path]

## The assertion

**Sender:** [entity, signer, counsel]
**Asserted right:** [trademark / copyright / both — with specifics, reg numbers, jurisdictions]
**Alleged conduct:** [their version, one paragraph]
**Demand:** [list — specific asks]
**Their stated deadline:** [date]
**Tone:** [firm / soft / scorched-earth]

## Rights validity

[Registrations as asserted — `[SME VERIFY]` against the register; common-law claims evaluated against the evidence cited]

## Legal basis cited

[Each citation inline-tagged with `[SME VERIFY: applicability / currency / jurisdiction]` and source `[Westlaw / user provided / model knowledge — verify / web search — verify]`. Do not rely on any citation here without independent check.]

## Plausibility assessment

- **Confusion / similarity / infringement on the facts:** [read]
- **Overbreadth:** [read]
- **Timing issues (laches, SoL, registration timing):** [read]
- **Forum:** [their likely forum; DJ opportunity]

## Our exposure

- **Actually infringing?** [honest look]
- **Cost of compliance vs. cost of fight:** [read]
- **Sender credibility:** [troll / real claimant / repeat plaintiff — with any public-docket evidence]
- **Collateral stakes:** [brand, customers, precedent]

**Triage rating:** [substantial / debatable / weak / frivolous] — *structured read for routing, not a merit opinion; `[SME VERIFY]`*

## Options

### A. Comply quickly
[Rationale, tradeoffs, next step]

### B. Negotiate
[Rationale, tradeoffs, next step]

### C. Respond firmly
[Rationale, tradeoffs, next step]

### D. Ignore + preserve
[Rationale, tradeoffs, next step]

### E. Pre-empt (DJ)
[Rationale, tradeoffs, next step]

### F. File to cancel / invalidate
[Rationale, tradeoffs, next step]

**Recommendation:** [A/B/C/D/E/F] — [two sentences why] — `[SME VERIFY: counsel to confirm before executing]`

## Deadlines

- **Their stated deadline:** [date]
- **Our internal decision deadline:** [date]
- **Legal deadlines on any underlying claim:** [SoL, cure, procedural — with dates]

## Immediate actions

- [ ] Legal hold issued — [yes/no]
- [ ] Matter created in log — [yes/no/TBD]
- [ ] Counsel assigned — [who]
- [ ] Insurance tendered — [yes/no/N-A]
- [ ] Internal escalation — [who/when]
```
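
The template requires two tags on every citation under `## Legal basis cited`: an `[SME VERIFY]` tag and a source tag. A minimal sketch of that check follows, assuming one citation per `- ` bullet line. The function name `untagged_citations` and the bullet layout are illustrative assumptions, not part of the plugin.

```python
import re

# Tag shapes taken from the memo template.
VERIFY_TAG = re.compile(r"\[SME VERIFY[^\]]*\]")
# Match on the label prefix so any trailing "verify" suffix is accepted.
SOURCE_TAG = re.compile(
    r"\[(?:Westlaw|user provided|model knowledge|web search)[^\]]*\]"
)


def untagged_citations(memo: str) -> list[str]:
    """Hypothetical helper: return citation lines missing either tag."""
    missing = []
    in_section = False
    for line in memo.splitlines():
        if line.startswith("## "):
            # Every level-2 heading either enters or leaves the section.
            in_section = line.strip() == "## Legal basis cited"
            continue
        # Assumption: each citation sits on its own "- " bullet line.
        if in_section and line.startswith("- "):
            if not (VERIFY_TAG.search(line) and SOURCE_TAG.search(line)):
                missing.append(line)
    return missing
```

An empty result means only that the tags are present. It says nothing about whether a citation is applicable, current, or real.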

**Privilege inheritance block — pick by role and matter type.** Read `## Who's using this` (Role) in the plugin config and the matter type (trademark / copyright / patent / OSS / other). This triage records a first-pass merit read on an adverse assertion; whether it's actually privileged depends on who prepared it and what it's about. Getting this wrong in either direction is harmful — a false "privileged" marking creates a discoverable admission that reads as a concession; under-marking a genuinely privileged memo can waive the protection. Insert exactly one of the following:

- **Role = Lawyer / legal professional:**
  > **Privilege inheritance.** This triage records our first-pass merit read and response posture on an adverse assertion. It is attorney-client and/or work-product material. Do not forward, attach to an insurance tender without scrubbing, or share with counterparty. Store with privileged matter material and mark per house privilege conventions.

- **Role = Registered patent agent, matter is a patent matter before the USPTO:**
  > **Privilege (patent agent-client).** This triage is privileged under the federal patent agent-client privilege recognized in *In re Queen's University at Kingston*, 820 F.3d 1287 (Fed. Cir. 2016), because it relates to a matter reasonably necessary and incident to the prosecution of patents before the USPTO. That privilege is narrow: it does not extend to matters outside USPTO practice. Do not forward, attach to an insurance tender without scrubbing, or share with counterparty. Bring to supervising counsel for matter-specific privilege decisions.

- **Role = Registered patent agent, matter is NOT a patent matter before the USPTO** (trademark, copyright, OSS, trade secret, contract, or anything else outside patent practice before the USPTO):
  > **CONFIDENTIAL — NOT PRIVILEGED.** This triage is not privileged because a registered patent agent's privilege is limited to patent prosecution before the USPTO (*In re Queen's University at Kingston*, 820 F.3d 1287 (Fed. Cir. 2016)). A trademark, copyright, OSS, or other non-patent matter falls outside that privilege. Treat this document as confidential, store it with care, bring it to counsel, and let counsel mark it. Do not forward it as a privileged document.

- **Role = Non-lawyer and not a registered patent agent:**
  > **CONFIDENTIAL — NOT PRIVILEGED.** This document is not privileged unless and until reviewed by a licensed attorney. Treat it as confidential; do not forward to anyone outside the legal review chain; bring it to counsel and let counsel mark it. Forwarding this document as "privileged" before an attorney reviews it does not make it so and can harm you if the matter becomes contested.
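
The four cases above can be sketched as a single selection function, which makes it visible that exactly one block applies. The names `Role`, `Block`, `pick_privilege_block`, and the `before_uspto` flag are illustrative assumptions. The sketch also assumes that a patent agent's patent matter that is not before the USPTO counts as "outside USPTO practice" and takes the not-privileged block.

```python
from enum import Enum


class Role(Enum):
    # Hypothetical encoding of the Role field in the plugin config.
    LAWYER = "lawyer / legal professional"
    PATENT_AGENT = "registered patent agent"
    NON_LAWYER = "non-lawyer"


class Block(Enum):
    # One member per privilege block in the list.
    ATTORNEY = "privilege inheritance"
    AGENT_PRIVILEGED = "privilege (patent agent-client)"
    AGENT_NOT_PRIVILEGED = "not privileged (patent agent)"
    NON_LAWYER_NOT_PRIVILEGED = "not privileged (non-lawyer)"


def pick_privilege_block(role: Role, matter_type: str, before_uspto: bool) -> Block:
    """Hypothetical helper: return the one block to insert in the memo."""
    if role is Role.LAWYER:
        # Matter type does not affect the lawyer block.
        return Block.ATTORNEY
    if role is Role.PATENT_AGENT:
        # Both conditions are required: a patent matter, and before the USPTO.
        if matter_type == "patent" and before_uspto:
            return Block.AGENT_PRIVILEGED
        # Assumption: a patent matter outside the USPTO lands here too.
        return Block.AGENT_NOT_PRIVILEGED
    return Block.NON_LAWYER_NOT_PRIVILEGED
```

The patent-agent branch falls back to the not-privileged block, so the narrow privilege is asserted only when both of its conditions are affirmatively met.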

Close the in-chat presentation with this guardrail verbatim:

> This is a triage memo, not advice. The strength assessment above is a first read based on the letter alone — it does not account for facts you haven't told me, registrations I can't verify, or jurisdictional issues. An attorney evaluates before you respond, decide to ignore, or commit to a path.

If the user is a non-lawyer, add the "find-an-attorney" routing paragraph from send mode.

### Step 7: Hand off

Based on the recommendation and user confirmation:

- Respond firmly → hand off to `/ip-legal:cease-desist --send` with context pre-populated as a response letter (this triggers the send-mode gate anew).
- Negotiate → start a holding letter / negotiation track in the matter.
- Pre-empt or file to cancel → escalate to outside counsel per the practice profile's IP litigation row; do not draft.
- Matter creation → if no matter exists yet and the dispute is material, offer `/ip-legal:matter-workspace new <slug>` pre-populated.
- Comply / ignore → log the decision in the matter history; issue or confirm the legal hold; close the triage record.
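
The hand-off rules above can be sketched as a lookup from the memo's option letter (A to F) to next steps. The function `next_steps`, its parameters, and the choice to list the matter-creation offer first are illustrative assumptions.

```python
# Options A (comply) and D (ignore + preserve) share one close-out path.
CLOSE_OUT = [
    "log the decision in the matter history",
    "issue or confirm the legal hold",
    "close the triage record",
]
# Options E (pre-empt) and F (file to cancel) are escalated, never drafted.
ESCALATE = ["escalate to outside counsel; do not draft"]

ROUTES = {
    "A": CLOSE_OUT,
    "B": ["start a holding letter / negotiation track"],
    "C": ["hand off to /ip-legal:cease-desist --send as a response letter"],
    "D": CLOSE_OUT,
    "E": ESCALATE,
    "F": ESCALATE,
}


def next_steps(
    option: str, *, user_confirmed: bool, has_matter: bool, material: bool
) -> list[str]:
    """Hypothetical helper: list hand-off steps for a recommendation."""
    if option not in ROUTES:
        raise ValueError(f"unknown option: {option!r}")
    if not user_confirmed:
        # Nothing is handed off until the user confirms the recommendation.
        return []
    steps = []
    if material and not has_matter:
        # Offered, not executed. Assumption: the offer comes first.
        steps.append("offer /ip-legal:matter-workspace new <slug>")
    return steps + ROUTES[option]
```

Matter creation is kept out of the lookup table because it depends on the state of the matter log, not on which option was recommended.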

## Decision posture

Per `## Decision posture on subjective legal calls` in the practice profile: do not silently decide a call is fine when it is uncertain whether there is infringement, whether a mark is confusingly similar, whether a work is substantially similar, whether a claim is colorable, or whether sending is safe. Flag it for attorney review, surface the factors cutting both ways, and note the uncertainty. Sending a C&D on an assumption is a one-way door; surfacing doubt is a two-way door.
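
One way to picture this posture is a review flag that cannot be built unless it carries factors on both sides and a stated uncertainty. The class `ReviewFlag`, its fields, and the rendered layout are illustrative assumptions; only the `[SME VERIFY]` tag comes from the memo template.

```python
from dataclasses import dataclass


@dataclass(frozen=True)
class ReviewFlag:
    """Hypothetical record for one uncertain legal call."""

    question: str
    factors_for: tuple[str, ...]
    factors_against: tuple[str, ...]
    uncertainty: str

    def __post_init__(self) -> None:
        # A one-sided flag is a silent decision in disguise, so reject it.
        if not self.factors_for or not self.factors_against:
            raise ValueError("list factors cutting both ways")
        if not self.uncertainty.strip():
            raise ValueError("state the uncertainty")

    def render(self) -> str:
        # Assumed layout: one tagged question line, then three bullets.
        return "\n".join([
            f"[SME VERIFY] {self.question}",
            f"- For: {'; '.join(self.factors_for)}",
            f"- Against: {'; '.join(self.factors_against)}",
            f"- Uncertainty: {self.uncertainty}",
        ])
```

The record deliberately has no verdict field: it routes the question to an attorney and does not answer it.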

## What this skill does not do

- **Send the letter.** Drafting only. The user sends, after approval.
- **Research citations.** Placeholders stay placeholders unless the user provides authorities or a connected research tool returns them. Inventing cites creates professional-responsibility exposure.
- **Bypass the gate.** The send-mode gate runs every time. There is no `--skip-gate` flag; if one existed, the skill would log the skip in the draft file.
- **Decide merit definitively on the receive side.** The rating is a structured read for routing; a formal merit opinion lives with counsel.
- **Validate the sender's cited law.** Flags each citation for the user; does not autonomously call a claim valid or invalid.
- **Make the matter-creation call.** Surfaces the recommendation; user decides.
