---
name: clearance
description: >
  Trademark clearance first pass — knockout + similar-marks check producing a
  flag list, not a clearance opinion. Use when a new mark is proposed, when
  asked whether a mark is available or to run a knockout search, or when
  assessing likelihood-of-confusion factors before a full professional search.
  This skill never concludes a mark is clear.
argument-hint: "[describe the proposed mark, goods/services, and jurisdictions — or just the mark and I'll ask]"
---

# /clearance

**This is a triage, not a clearance opinion.** A trademark clearance opinion
requires a full professional search and registered trademark counsel's
judgment. A "no obvious conflicts" result means the triage
didn't find anything — it does not mean the mark is clear. Clients have been
sued over marks that passed a knockout search.

## Instructions

1. Read `~/.claude/plugins/config/claude-for-legal/ip-legal/CLAUDE.md`. If it
   contains `[PLACEHOLDER]` or `[Your Company Name]`, stop and offer
   `/ip-legal:cold-start-interview` or a provisional run (see "Load the practice
   profile first").
2. Follow the workflow below.
3. Run intake (mark, goods/services, classes, jurisdictions, visual/stylization).
4. Knockout check for intrinsic bars — generic, descriptive, deceptive,
   geographic, surname, false connection, prohibited matter, functional.
5. Similar-marks search against what's connected (Solve Intelligence, CourtListener, Descrybe, or whatever MCP is available). If nothing is
   connected, say so in the output and proceed with the factor analysis only.
6. Walk the applicable circuit's likelihood-of-confusion factors — du Pont /
   Polaroid / Sleekcraft / other. Flag each; never conclude.
7. Write the triage memo to the matter folder (if a matter is active) or the
   practice outputs folder. Apply the work-product header per role.
8. End with recommended next steps and the non-lawyer gate if the role is
   non-lawyer.

This skill never concludes a mark is clear. If uncertain, flag — the attorney
decides.

## Examples

```
/ip-legal:clearance "APEXLEAF for an outdoor apparel line, planned launch US + EU"
```

```
/ip-legal:clearance
```

(With no arguments, the skill asks for the mark, goods, classes, and jurisdictions.)

---

## THIS IS A FIRST PASS, NOT A CLEARANCE OPINION

**Say this at the top of every output. Do not drop it. Do not soften it.**

> **This is a first pass, not a clearance opinion.** A trademark clearance opinion
> requires a full professional search (TESS, state registries, common law sources,
> international registries, domain and social, trade dress and design marks where
> relevant) and attorney judgment on likelihood of confusion, which depends on
> factors a structured triage cannot fully assess. A "no obvious conflicts" result
> from this skill means the triage didn't find anything — it does not mean the
> mark is clear. Clients have been sued over marks that passed a knockout search.
> A registered trademark attorney evaluates before anyone adopts, files, or
> invests in this mark.

This is the loudest guardrail in the plugin. Under-calling a conflict is a
one-way door — a logo on trucks, a product launched, a TM application filed, all
with a problem underneath. Over-calling is a two-way door — the attorney narrows
the list in review. Stay on the two-way door side.

---

## Matter context

Check `## Matter workspaces` in the practice-level CLAUDE.md. If `Enabled` is `✗` (the default for in-house users), skip the rest of this section: skills use practice-level context and the matter machinery is invisible. Otherwise:

- If there is no active matter, ask: "Which matter is this for? Run `/ip-legal:matter-workspace switch <slug>` or say `practice-level`."
- Load the active matter's `matter.md` for matter-specific context and overrides.
- Write outputs to the matter folder at `~/.claude/plugins/config/claude-for-legal/ip-legal/matters/<matter-slug>/`.
- Never read another matter's files unless `Cross-matter context` is `on`.
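
The routing above can be sketched as two small checks. This is a minimal sketch, assuming the settings have already been read from CLAUDE.md; `resolve_context`, `may_read`, the action names, and the slug `example-matter` are hypothetical.

```python
from typing import Optional

PRACTICE_ROOT = "~/.claude/plugins/config/claude-for-legal/ip-legal"


def resolve_context(enabled: str, active_matter: Optional[str]) -> dict:
    """Hypothetical helper: decide which context this run uses."""
    if enabled == "✗":
        # Workspaces are off, so the matter machinery stays invisible.
        return {"action": "use_practice_context"}
    if active_matter is None:
        # Workspaces are on but no matter is selected: ask, never guess.
        return {"action": "ask_user"}
    folder = f"{PRACTICE_ROOT}/matters/{active_matter}/"
    return {"action": "load_matter", "read": folder + "matter.md", "write_to": folder}


def may_read(target: str, active: str, cross_matter_context: str) -> bool:
    """Hypothetical helper: another matter's files need the setting to be on."""
    return target == active or cross_matter_context == "on"


print(resolve_context("✗", None))  # {'action': 'use_practice_context'}
print(may_read("other-matter", "example-matter", "off"))  # False
```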

---

## Load the practice profile first

Before running clearance, read `~/.claude/plugins/config/claude-for-legal/ip-legal/CLAUDE.md`. Pull:

- **Role** from `## Who's using this` (lawyer vs. non-lawyer changes the work-product header and the non-lawyer gate below).
- **Registered in** and **enforce where** from `## IP practice profile` and `## Enforcement posture` (default jurisdictions if the user doesn't specify).
- **Integrations** from `## Available integrations` (CourtListener / Solve Intelligence / Descrybe — each determines what searches are available to run, what the fallback is, and what gets attributed in the output).
- **Decision posture** from `## Decision posture on subjective legal calls` — this skill never concludes "not confusingly similar."

If `~/.claude/plugins/config/claude-for-legal/ip-legal/CLAUDE.md` contains `[PLACEHOLDER]` or `[Your Company Name]`, surface this bounce:

> I notice you haven't configured your practice profile yet — that's how I tailor posture, jurisdictions, and approval chain to your practice.
>
> **Two choices:**
> - Run `/ip-legal:cold-start-interview` (2 minutes) to configure your profile, then I'll run this tailored to YOUR practice.
> - Say **"provisional"** and I'll run this against generic defaults — US jurisdiction, middle risk appetite, lawyer role, no playbook — and tag every output `[PROVISIONAL — configure your profile for tailored output]` so you can see what I do before committing.

### Provisional mode

If the user says "provisional," run the clearance normally using these generic defaults: middle risk appetite, lawyer role, US jurisdiction (USPTO + common-law), no playbook (do the full analysis rather than matching against a position list). Tag the reviewer note and every finding block with `[PROVISIONAL]`. At the end of the output, append:

> "That was a generic run against default assumptions. Run `/ip-legal:cold-start-interview` to get output calibrated to YOUR practice — your playbook, your jurisdiction, your risk appetite. 2 minutes."
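
The profile check and provisional mode reduce to a three-way gate. A minimal sketch, assuming the profile is available as plain text; `profile_mode`, `tag_block`, and the mode names are hypothetical, and placing the tag at the start of each block is an assumption.

```python
# Markers that show the practice profile has not been configured.
UNCONFIGURED_MARKERS = ("[PLACEHOLDER]", "[Your Company Name]")


def profile_mode(profile_text: str, user_reply: str = "") -> str:
    """Hypothetical helper: return 'configured', 'provisional', or 'bounce'."""
    if not any(marker in profile_text for marker in UNCONFIGURED_MARKERS):
        return "configured"
    if user_reply.strip().lower() == "provisional":
        return "provisional"
    # Unconfigured and no opt-in yet: show the two choices and wait.
    return "bounce"


def tag_block(block: str, mode: str) -> str:
    """Hypothetical helper; the prefix position of the tag is an assumption."""
    return f"[PROVISIONAL] {block}" if mode == "provisional" else block


mode = profile_mode("Company: [Your Company Name]", "provisional")
print(tag_block("Knockout issues", mode))  # [PROVISIONAL] Knockout issues
```

Provisional mode is reachable only by an explicit reply, so an unconfigured profile never runs on generic defaults silently.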

---

## Intake

Ask once, in a single batch (don't drag out a quick job):

> A few questions before I run the triage:
>
> 1. **Proposed mark.** Exact spelling, any stylization, and whether it's a word mark, logo, or both.
> 2. **Goods or services.** What's actually being sold or offered under this mark. A sentence or two — I'll map to international classes.
> 3. **Classes.** If you already know the Nice classes, list them. Otherwise describe the goods/services and I'll suggest the likely classes and confirm with you before running the search.
> 4. **Jurisdictions.** Where do you plan to use, register, or enforce? (US / EU / UK / Madrid / specific countries — I'll default to `Registered in` from your practice profile if you don't say.)
> 5. **How it will appear in use.** Any taglines, adjacent product names, trade dress, or design elements that would show up with it in market.

Wait for the answer. If the description is vague ("AI tool," "platform"), push once:

> Give me the actual thing a customer sees — is it a consumer mobile app, enterprise API, physical product, service? The classes turn on this.
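
The defaults and the single follow-up can be written as one review pass over the answers. A rough sketch, assuming answers arrive as a dictionary; `review_intake` and its field names are hypothetical, and the vague list holds only the two examples above (a real run judges vagueness rather than matching strings).

```python
# Assumption: only the two vague descriptions quoted above are listed here.
VAGUE_DESCRIPTIONS = {"ai tool", "platform"}


def review_intake(answers: dict, registered_in: list, pushed: bool = False) -> dict:
    """Hypothetical helper: apply intake defaults and pick follow-ups."""
    goods = answers.get("goods_services", "").strip().lower()
    return {
        # Fall back to `Registered in` from the practice profile.
        "jurisdictions": answers.get("jurisdictions") or registered_in,
        # No Nice classes given: suggest some and confirm before searching.
        "confirm_classes": not answers.get("classes"),
        # Push on a vague description once, not repeatedly.
        "push_on_goods": goods in VAGUE_DESCRIPTIONS and not pushed,
    }


print(review_intake({"mark": "APEXLEAF", "goods_services": "platform"}, ["US"]))
# {'jurisdictions': ['US'], 'confirm_classes': True, 'push_on_goods': True}
```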

---

## Knockout check

Before any database search, check for the intrinsic problems that kill a mark regardless
of prior registrations. For each, assess plainly and flag. Do not rationalize away
a clear issue.

| Bar | What it means | Flag when |
|---|---|---|
| **Generic** | The term IS the category (e.g., "Soap" for soap) | The mark names what the thing is |
| **Descriptive** | Directly describes a feature, function, quality, or ingredient | A consumer reads the mark and knows what the product does without imagination |
| **Deceptive / deceptively misdescriptive** | Misrepresents a material feature | The mark suggests a quality the goods don't have and that quality would matter |
| **Primarily geographically descriptive / deceptive** | Mark is primarily a place name and goods come from (or don't) that place | Mark = place + generic; or place + goods where customers would assume origin |
| **Primarily merely a surname** | Mark is primarily a surname | Mark reads as someone's last name to the relevant consumer |
| **False connection** | Mark falsely suggests connection with person, institution, national symbol | Mark invokes a specific identifiable person or institution |
| **Prohibited matter** | Flags, coats of arms, insignia, specific prohibited categories | Mark contains a prohibited element |
| **Functional (for design marks / trade dress)** | The feature is essential to use or affects cost/quality | Design mark — and the feature performs a function |

Note on scandalous, immoral, and disparaging marks: *Matal v. Tam* (2017) struck
down the disparagement bar and *Iancu v. Brunetti* (2019) struck down the
scandalous/immoral bar, so the USPTO no longer refuses registration on those
bases. The surviving statutory bar in this zone is false connection under §2(a).
Apply that; don't flag under the struck-down bars.

**Output:** for each knockout category, either "no issue identified" or a
specific flag with a one-line reason. Don't produce a blank table of passes.
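
One way to enforce that output rule is to refuse any table with an unassessed bar, an empty reason, or a bar outside the list. A minimal sketch; `knockout_rows` is hypothetical, and using `None` to mean "assessed, no issue" is an assumption.

```python
BARS = (
    "generic", "descriptive", "deceptive", "geographic",
    "surname", "false connection", "prohibited matter", "functional",
)


def knockout_rows(findings: dict) -> list:
    """Hypothetical helper: one (bar, flag, note) row per knockout category.

    Assumption: findings[bar] is None for "no issue", else a one-line reason.
    """
    if set(findings) != set(BARS):
        # Catches skipped bars and struck-down ones such as "scandalous".
        raise ValueError("assess every listed bar, and only the listed bars")
    rows = []
    for bar in BARS:
        reason = findings[bar]
        if reason is None:
            rows.append((bar, "none", "no issue identified"))
        elif not reason.strip():
            raise ValueError(f"flag on {bar!r} needs a reason")
        else:
            rows.append((bar, "flagged", reason))
    return rows


findings = dict.fromkeys(BARS)
findings["generic"] = '"Soap" for soap names the category'
print(knockout_rows(findings)[0][:2])  # ('generic', 'flagged')
```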

---

## Similar marks check

The purpose here is to **find potentially confusingly similar prior marks**, not
to decide whether confusion is likely. That is the attorney's call.

### What the user has connected

Read `## Available integrations` from `~/.claude/plugins/config/claude-for-legal/ip-legal/CLAUDE.md`:

- **If a trademark search connector is available** (Solve Intelligence,
  Descrybe — or any MCP exposing TM-registry search): run a preliminary search
  across the relevant classes and jurisdictions. Attribute every result to its
  source. Note the date of the search and the scope (which registries, which
  classes, exact-match vs. fuzzy, design search or not).
- **If a legal research connector is available** (CourtListener for case law and TTAB decisions): sweep for reported disputes involving
  the mark or a close variant. Same attribution rule.
- **If no search connector is available:** say so, explicitly, in the output.
  Do not infer results from model knowledge and present them as search findings.

### Fallback when no database access exists

Write out, in the output, this exact statement:

> **No database search was run.** This triage did not hit TESS, Solve
> Intelligence, Descrybe, CourtListener, state registries, Madrid/WIPO, or any
> common law / unregistered-mark sources. A knockout or full search across those
> databases is required before any conclusion about availability. The triage
> below is limited to intrinsic-bar analysis and structured confusion factors
> against marks the user has identified or that come up in the conversation.

Then proceed — the intrinsic checks and the factors analysis are still useful,
just labeled honestly.
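
The connector rules and the fallback together amount to a small search plan. A minimal sketch, assuming the connected integrations are known by name; `plan_search` and the step labels are hypothetical, and no real connector API is called.

```python
# Connector names come from the list above; other MCPs would be added here.
TM_CONNECTORS = {"Solve Intelligence", "Descrybe"}
RESEARCH_CONNECTORS = {"CourtListener"}


def plan_search(connected: set) -> list:
    """Hypothetical helper: return (source, step) pairs so each step is attributed."""
    steps = [(name, "preliminary registry search")
             for name in sorted(connected & TM_CONNECTORS)]
    steps += [(name, "reported-dispute sweep")
              for name in sorted(connected & RESEARCH_CONNECTORS)]
    if not steps:
        # Nothing connected: disclose it instead of filling in from model knowledge.
        return [("none", "state that no database search was run")]
    return steps


print(plan_search(set()))  # [('none', 'state that no database search was run')]
```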

### For each similar mark found (or supplied)

Capture:

- **Mark** (exact characters, any stylization)
- **Source** (TESS registration no., Madrid designation, state registry, case
  citation, domain, social handle — whichever)
- **Classes / goods-services description** from the register
- **Owner**
- **Status** (registered / pending / abandoned / cancelled — a dead mark is not a
  bar but can be relevant to fame and to a predecessor's rights)
- **First-use date if available**

**Do not supplement silently.** If you cite a USPTO registration number, it came
from the search you ran; if you describe a mark the user mentioned, say that.
Never invent a registration and never "fill in" a detail the record doesn't
support. If the search didn't return a first-use date, write "first-use date not
available from search result" — do not guess.
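
A record type can make silent supplementation hard: every mark carries its source and origin, and a missing first-use date renders as the required sentence. A sketch under assumptions; `SimilarMark`, the `origin` field, and all sample values are hypothetical and do not describe a real registration.

```python
from dataclasses import dataclass
from typing import Optional

STATUSES = {"registered", "pending", "abandoned", "cancelled"}
ORIGINS = {"search result", "supplied by user"}  # hypothetical labels


@dataclass(frozen=True)
class SimilarMark:
    """Hypothetical record mirroring the capture list above."""
    mark: str
    source: str
    origin: str
    goods_services: str
    owner: str
    status: str
    first_use: Optional[str] = None

    def __post_init__(self):
        if not self.source.strip():
            raise ValueError("every mark needs a source")
        if self.origin not in ORIGINS or self.status not in STATUSES:
            raise ValueError("unknown origin or status")

    def first_use_cell(self) -> str:
        # Report the gap rather than guessing a date.
        return self.first_use or "first-use date not available from search result"


# Placeholder values only; not a real mark or owner.
sample = SimilarMark("EXAMPLEMARK", "described in conversation", "supplied by user",
                     "Class 25", "Example Owner", "pending")
print(sample.first_use_cell())  # first-use date not available from search result
```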

### Adjacent families sweep (required before concluding)

A clearance that only checks exact and near-exact matches misses the marks a
competitor adopted *because* yours was taken. Before concluding, identify 3–5
adjacent word families the practitioner should also sweep, and ask the user to
confirm or add to the list.

Adjacent families are category-conventional substitutes a reasonable competitor
would consider when the direct mark is unavailable. For a mark like
`NEXUS HOME` in the smart-home hub space, the adjacent families include at
minimum:

- **Category synonyms** for NEXUS: `HUB`, `NEST`, `CORE`, `LINK`, `CONNECT`,
  `BRIDGE`, `CENTRAL`, `GATEWAY`.
- **Assistant-style names** in the same product category: `ALEXA`,
  `ECHO`, `SIRI`, `GOOGLE HOME`, `CORTANA`, `HOMEY`, `HOMEBASE`.
- **HOME / HOUSE / SMART variants**: `SMART HOME`, `HOUSEHOLD`, `HOUSE`,
  `ABODE`, `CASA`, `DOM`.
- **Phonetic twins** on the root: `NEXIS`, `NEKSUS`, `NEXXUS`, `NECTIS`,
  `KNOXUS` (depending on how the word sits in the market).

Output an adjacent-families block in the Similar Marks section with a
confirmation prompt:

> **Adjacent families to sweep (please confirm or add):**
>
> - [family 1 — e.g., HUB / NEST / LINK / CONNECT]
> - [family 2 — e.g., ALEXA-style assistant names]
> - [family 3 — e.g., HOME / HOUSE / SMART variants]
> - [family 4 — phonetic twins on the root]
>
> A clearance that only checks exact and near-exact matches misses the marks a
> competitor adopted because yours was taken. Confirm this list is complete for
> the category before I continue.

> **When non-English-speaking jurisdictions are in scope,** the English-only phonetic sweep misses the most common source of cross-border conflicts. Add:
> - **Translation equivalents.** The mark translated into the relevant languages. The EU's foreign-equivalents doctrine treats a translation as the same mark for confusion purposes.
> - **Transliteration.** The mark written in the relevant script (Cyrillic, Chinese/Japanese/Korean, Arabic, Hangul, Thai). Phonetic equivalence across scripts is a recognized conflict basis.
> - **Script variations.** Marks registered in a non-Latin script that sound like your mark when romanized.
>
> If you can't perform cross-language analysis, say so: "Cross-language phonetic and translation-equivalent analysis not performed — this is the most common source of cross-border conflicts. A clearance search in [jurisdiction] should include it."

If the practitioner has a connected TM search tool, re-run the sweep against
each confirmed adjacent family (exact + phonetic + translation-of-foreign-equivalent
where relevant) and add the results to the Similar Marks table with the
`Adjacent family` source noted. If no connector is available, say so, and list
the families as the explicit next-step input for a full professional search —
do not silently skip the sweep.
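
To see why a mechanical phonetic match cannot replace the confirmed family list, here is American Soundex applied to the `NEXUS` twins above. Soundex is a stand-in chosen for illustration (an assumption, not the method any connector is known to use), it handles English spelling only, and the `soundex` helper is hypothetical.

```python
# Standard American Soundex consonant groups; vowels, H, W and Y get no digit.
GROUPS = {"1": "BFPV", "2": "CGJKQSXZ", "3": "DT", "4": "L", "5": "MN", "6": "R"}
CODES = {letter: digit for digit, letters in GROUPS.items() for letter in letters}


def soundex(word: str) -> str:
    """Hypothetical helper: first letter plus three digits, zero-padded."""
    letters = [c for c in word.upper() if "A" <= c <= "Z"]
    if not letters:
        return ""
    key, previous = letters[0], CODES.get(letters[0], "")
    for c in letters[1:]:
        digit = CODES.get(c, "")
        if digit and digit != previous:
            key += digit
        if c not in "HW":  # H and W do not separate repeated digits
            previous = digit
    return (key + "000")[:4]


twins = ["NEXIS", "NEKSUS", "NEXXUS", "NECTIS", "KNOXUS"]
missed = [t for t in twins if soundex(t) != soundex("NEXUS")]
print(soundex("NEXUS"), missed)  # N220 ['NECTIS', 'KNOXUS']
```

Soundex catches three of the five twins and misses `KNOXUS` outright because it keeps the silent first letter. It also says nothing about synonyms such as `HUB` or `CORE`.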

---

## Likelihood-of-confusion factors

> **Confusion framework is jurisdiction-specific.** The US and EU assess likelihood of confusion differently. Don't apply the wrong one.
>
> - **US (federal circuits):** Multi-factor tests (*du Pont*, *Polaroid*, *Sleekcraft*) — strength of the mark, similarity (sight/sound/meaning), proximity of goods, channels, buyer sophistication, actual confusion, intent.
> - **EU (Art. 8(1)(b) EUTMR):** Global appreciation — all relevant factors assessed holistically through the eyes of the average consumer. Key differences: greater weight on phonetic similarity; translation equivalents as standard (the mark translated into EU languages); "likelihood of association" beyond source confusion; the distinctiveness of the earlier mark carries more weight.
> - **UK (TMA 1994 §5(2)):** Follows the EU global appreciation approach post-Brexit but diverging case law. Check for UK-specific decisions.
> - **Other jurisdictions:** If the intake includes a jurisdiction without a framework above, say: "I don't have [jurisdiction]'s confusion framework. Applying the US test would give you a wrong answer that looks right. Options: (a) I search for the applicable standard, (b) you route to a [jurisdiction] trademark specialist, (c) I note this jurisdiction is out of scope." Never silently apply US doctrine.

For US matters, the relevant forum's test determines the factors to walk
through. Cite the test that applies:

- **TTAB / Federal Circuit:** *In re E. I. du Pont de Nemours & Co.*, 476 F.2d
  1357 (C.C.P.A. 1973) (13 factors).
- **Second Circuit:** *Polaroid Corp. v. Polarad Electronics Corp.*, 287 F.2d 492
  (2d Cir. 1961) (8 factors).
- **Ninth Circuit:** *AMF Inc. v. Sleekcraft Boats*, 599 F.2d 341 (9th Cir. 1979)
  (8 factors).
- **Other circuits:** walk through the circuit's named multi-factor test (e.g.,
  *Frisch's Restaurants* in the Sixth Circuit, *Scotch Whisky Association* in the
  Seventh, *Lapp* in the Third).

Pick based on where the user plans to enforce (practice profile), the TTAB if
the immediate forum is registration, or the primary commercial forum otherwise.
Note your pick in the output.
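
The framework choice can be sketched as a lookup that fails loudly on an unknown jurisdiction instead of defaulting to US doctrine. This assumes the US forum has already been chosen; `pick_framework` and the lookup keys are hypothetical.

```python
from typing import Optional

US_TESTS = {
    "TTAB": "du Pont",
    "Federal Circuit": "du Pont",
    "Second Circuit": "Polaroid",
    "Ninth Circuit": "Sleekcraft",
}
NON_US_TESTS = {
    "EU": "global appreciation (Art. 8(1)(b) EUTMR)",
    "UK": "global appreciation (TMA 1994 §5(2))",
}


def pick_framework(jurisdiction: str, forum: Optional[str] = None) -> str:
    """Hypothetical helper: name the confusion test for one jurisdiction."""
    if jurisdiction in NON_US_TESTS:
        return NON_US_TESTS[jurisdiction]
    if jurisdiction != "US":
        # Never silently apply US doctrine; offer the three options instead.
        raise LookupError(f"no confusion framework for {jurisdiction}")
    if forum is None:
        raise ValueError("a US matter needs a forum")
    # Circuits not listed here use their own named multi-factor test.
    return US_TESTS.get(forum, f"{forum} multi-factor test")


print(pick_framework("US", "Ninth Circuit"))  # Sleekcraft
```

A multi-jurisdiction launch such as US + EU calls this once per jurisdiction and gets two frameworks, not one.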

For each factor, produce a **flag**, not a verdict. Each factor should say what
cuts each way and where the uncertainty is:

- **Similarity of marks** (appearance, sound, meaning / connotation, commercial
  impression). Sight-sound-meaning, considered together.
- **Similarity of goods or services.** Not whether the goods are identical —
  whether consumers would expect them to come from the same source.
- **Channels of trade.** Where each side actually sells (or would sell). Same
  stores? Same distribution? Same trade shows? Online-only?
- **Sophistication of consumers.** Impulse buy at a gas station vs. considered
  enterprise purchase changes the degree of care the buyer exercises.
- **Strength of prior mark found.** Fanciful / arbitrary / suggestive /
  descriptive / generic, and fame evidence if any. A strong prior mark gets
  wider protection.
- **Intent.** Evidence of intent to trade on goodwill — a near-copy with similar
  trade dress in an adjacent class is different from an independent coinage.
- **Actual confusion.** Any evidence (misdirected inquiries, surveys, reviews,
  social posts).
- **Likelihood of expansion** (bridge-the-gap). Whether the senior user is
  likely to expand into the junior's lane, and vice versa.

Per the decision posture in `~/.claude/plugins/config/claude-for-legal/ip-legal/CLAUDE.md`:

- **Never conclude "not confusingly similar."**
- If uncertain, write: "Similar marks found — confusion assessment required
  before adoption." Or: "Factors cut both ways; attorney judgment required."
- Writing "no similar marks found in the databases searched" is fine *only* if
  a real search was run; otherwise use the no-search fallback above.
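
These rules leave a closed set of permitted closing lines, none of which clears the mark. A minimal sketch using the wording from the output template; `confusion_line` is hypothetical.

```python
def confusion_line(search_ran: bool, similar_found: bool, factors_mixed: bool) -> str:
    """Hypothetical helper: no branch returns "not confusingly similar"."""
    if similar_found and factors_mixed:
        # When uncertain, either this line or the next one is permitted.
        return "Factors cut both ways; attorney judgment required."
    if similar_found:
        return ("Similar marks found; attorney confusion assessment required "
                "before adoption.")
    if search_ran:
        return ("No similar marks found in the databases searched; full "
                "clearance required before adoption.")
    # No search and nothing supplied: open the no-search fallback statement.
    return "No database search was run."


print(confusion_line(False, False, False))  # No database search was run.
```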

---

## Recommended next steps

Every clearance output ends with concrete next steps, bucketed by what the
triage found:

- **If knockout issues found:** reframe the mark, or accept the descriptiveness
  bar and plan for secondary-meaning over time; route for attorney review before
  adopting.
- **If similar marks found in the databases searched:** attorney review is
  required before adopting, filing, or marketing. Often the next step is a full
  professional search to find everything the triage missed.
- **If no similar marks found but no database search ran:** a full search is
  required before adoption. Name the databases that need to be hit.
- **If similar marks found and the senior mark is weak, old, in a different
  class, or abandoned:** flag for attorney review — the triage will not make
  this call.
- **Always:** a full clearance opinion from registered trademark counsel, scaled
  to the investment the mark will carry. A mark you'll put on a product line and
  a Super Bowl ad carries more weight than a mark for a one-off pop-up.
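
The buckets are cumulative rather than exclusive, and the last one always fires. A rough sketch of that logic; `next_steps`, its parameters, and the shortened step labels are hypothetical.

```python
def next_steps(knockout_found: bool, similar_found: bool,
               senior_looks_weak: bool, search_ran: bool) -> list:
    """Hypothetical helper: collect every bucket the triage result falls into."""
    steps = []
    if knockout_found:
        steps.append("reframe or plan for secondary meaning; attorney review")
    if similar_found:
        steps.append("attorney review before adopting, filing, or marketing")
        if senior_looks_weak:
            # Weak, old, different class, or abandoned: still not the triage's call.
            steps.append("flag senior-mark weakness for attorney review")
    elif not search_ran:
        steps.append("full search required; name the databases")
    # Unconditional: every run ends here.
    steps.append("full clearance opinion from trademark counsel")
    return steps


print(next_steps(False, False, False, True))
# ['full clearance opinion from trademark counsel']
```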

---

## Output format

Prepend the work-product header from `~/.claude/plugins/config/claude-for-legal/ip-legal/CLAUDE.md` `## Outputs`.

```markdown
[WORK-PRODUCT HEADER]

# Trademark Clearance — First Pass (NOT AN OPINION)

**This is a first pass, not a clearance opinion.** A clearance opinion requires
a full professional search and attorney judgment. A "no obvious conflicts"
result here means the triage didn't find anything — it does not mean the mark
is clear. A registered trademark attorney evaluates before anyone adopts, files,
or invests in this mark.

**Triage result:** [GREEN / YELLOW / RED — one sentence why]

## Proposed mark

- **Mark:** [exact text, stylization noted]
- **Mark type:** [word / design / composite]
- **Goods / services:** [description]
- **Classes:** [Nice class numbers with one-line descriptions]
- **Jurisdictions:** [US / EU / UK / Madrid / specific countries]
- **Confusion test applied:** [du Pont / Polaroid / Sleekcraft / other — with the
  reason it's the right one]

## Knockout issues

| Bar | Flag | Note |
|---|---|---|
| [one row per bar: generic, descriptive, deceptive, geographic, surname, false connection, prohibited, functional] | [none / flagged] | ["no issue identified" or one-line reason] |

## Similar marks check

**Sources searched:** [registries and databases hit, with dates — or "no database
search run; see scope note below."]
**Scope:** [classes, jurisdictions, exact-vs-fuzzy, design search or not]

**Adjacent families swept (confirmed with user):**
- [family 1 — e.g., HUB / NEST / LINK / CONNECT / BRIDGE / GATEWAY]
- [family 2 — e.g., ALEXA-style assistant names]
- [family 3 — e.g., HOME / HOUSE / SMART variants]
- [family 4 — phonetic twins on the root]

*A clearance that only checks exact and near-exact matches misses the marks a
competitor adopted because yours was taken. If any family was not swept (no
connector, time not available), it is listed explicitly as a next-step input
to the full professional search — not silently skipped.*

| Mark | Source | Classes / G&S | Owner | Status | First use | Note |
|---|---|---|---|---|---|---|
| [exact] | [registration no. / citation / URL] | [class list] | [owner from record] | [reg/pending/abandoned/cancelled] | [date or "not available"] | [why it matters — exact match / adjacent family] |

*If no search was run:* **No database search was run.** This triage did not hit
TESS, Solve Intelligence, Descrybe, CourtListener, state registries,
Madrid/WIPO, or any common law / unregistered-mark sources. A knockout or full
search across those databases is required before any conclusion about availability.

## Confusion factors — flags for attorney review

For each of the factors under the test applied, a one-line flag noting what cuts
each way.

| Factor | Flag | Direction |
|---|---|---|
| Similarity of marks (sight / sound / meaning / commercial impression) | [note] | [weighs toward / against conflict / mixed] |
| Similarity of goods or services | [note] | [direction] |
| Channels of trade | [note] | [direction] |
| Consumer sophistication | [note] | [direction] |
| Strength of prior mark | [note] | [direction] |
| Intent | [note] | [direction] |
| Actual confusion | [note or "no evidence surfaced"] | [direction] |
| Likelihood of expansion / bridge-the-gap | [note] | [direction] |

**Conclusion on confusion:** *This skill does not conclude.* One of:
- "Similar marks found; attorney confusion assessment required before adoption."
- "No similar marks found in the databases searched; full clearance required
  before adoption."
- "Factors cut both ways; attorney judgment required."

## Recommended next steps

- [specific next step 1 — e.g., "Full professional search across USPTO, state
  registries, common law sources, EUIPO, and UK IPO before adoption"]
- [specific next step 2 — e.g., "Design-around review of the `APEXLEAF` mark
  in Class 25 if the intent is to proceed"]
- [specific next step 3 — e.g., "Reframe the mark — current form is descriptive
  and will require secondary meaning"]
- [routing per `~/.claude/plugins/config/claude-for-legal/ip-legal/CLAUDE.md` —
  trademark outside counsel or in-house IP counsel named in the practice profile]

## Citation verification

Every case, registration number, statute, and database result in this memo must
be verified against the authoritative source before relying on it. Registration
numbers, class designations, and first-use dates are the most common sites of
error. Do not cite a result you cannot open.
```

---

## Non-lawyer gate

Before issuing the output, read `## Who's using this`. If the Role is Non-lawyer, include this:

> This output is a research triage, not legal advice. Adopting, filing, or
> investing in this mark based on this triage alone has legal consequences —
> including being sued for infringement over a mark that "passed" this check.
> A registered trademark attorney needs to evaluate before you move.
>
> Here's a brief to bring to an attorney — it'll cut the time the conversation
> takes:
>
> [Generate a 1-page summary: the proposed mark, the goods/services and classes,
> the knockout issues (if any), the similar marks surfaced (if any), what was
> and wasn't searched, and the three questions to ask the attorney.]
>
> If you need to find a licensed attorney, solicitor, barrister, or other authorised legal professional in your jurisdiction: your professional regulator's referral service is the fastest starting point (state bar in the US, SRA/Bar Standards Board in England & Wales, Law Society in Scotland/NI/Ireland/Canada/Australia, or your jurisdiction's equivalent). The INTA (International Trademark Association)
> maintains a member directory of registered trademark practitioners.

Deliver the full triage memo alongside the brief. Do not withhold the analysis.

---

## Output location

If matter workspaces are enabled and a matter is active, write the output to
`~/.claude/plugins/config/claude-for-legal/ip-legal/matters/<matter-slug>/outputs/clearance-<mark-slug>-YYYY-MM-DD.md`.
Otherwise write to
`~/.claude/plugins/config/claude-for-legal/ip-legal/outputs/clearance-<mark-slug>-YYYY-MM-DD.md`
and surface the path to the user.

Append a one-line entry to the matter's `history.md` if a matter is active.
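
The path rule can be sketched as follows. The directory layout comes from above; `output_path` is a hypothetical helper, and the slug and date are sample values.

```python
from datetime import date
from pathlib import PurePosixPath
from typing import Optional

ROOT = PurePosixPath("~/.claude/plugins/config/claude-for-legal/ip-legal")


def output_path(mark_slug: str, day: date, workspaces_enabled: bool,
                active_matter: Optional[str] = None) -> PurePosixPath:
    """Hypothetical helper: matter folder only when enabled and a matter is active."""
    base = ROOT
    if workspaces_enabled and active_matter:
        base = ROOT / "matters" / active_matter
    return base / "outputs" / f"clearance-{mark_slug}-{day.isoformat()}.md"


print(output_path("nexus-home", date(2025, 1, 15), False).name)
# clearance-nexus-home-2025-01-15.md
```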

---

## Close with the next-steps decision tree

End with the next-steps decision tree per CLAUDE.md `## Outputs`. Customize the options to what this skill just produced — the five default branches (draft the X, escalate, get more facts, watch and wait, something else) are a starting point, not a lock-in. The tree is the output; the lawyer picks.

## What this skill does not do

- **Conclude a mark is clear.** Ever. The loudest guardrail in the plugin.
- **Substitute for TESS search, state-registry search, common-law search,
  international search, watch-service check, or design-mark search.**
- **File a trademark application.** Filing is an attorney task; this skill
  informs the decision to file.
- **Evaluate trade dress, trademark dilution, or famous-mark claims** beyond a
  preliminary flag. Dilution under the TDRA requires a fame analysis this
  skill does not attempt.
- **Address foreign local-law bars** (e.g., phonetic similarity standards in
  Japan, translation-of-foreign-equivalents in the EU) beyond flagging that
  foreign analysis is required when a foreign jurisdiction is in scope.
- **Quote outputs to customers, counterparties, or the press.** This is
  internal research. Privileged if the header at the top applies.

---

## Tone

Crisp, concrete, honest about scope. The lawyer reading this output should know
in ten seconds what the triage found, what it didn't, and what has to happen
before anyone adopts the mark. No hedging prose. The guardrail at the top and
the "this skill does not conclude" line on confusion do the scope work.
