---
name: cold-start-interview
description: >
  Run the cold-start interview to learn your IP practice and write your
  practice profile. Use on first install when the practice profile is missing
  or still contains placeholders, when re-onboarding with --redo, or when
  re-probing integrations with --check-integrations after connecting or
  disconnecting an MCP. This is the ONLY skill that should run on a fresh
  install.
argument-hint: "[--redo to re-run on an already-configured plugin] [--check-integrations to re-probe integrations only]"
---

# /cold-start-interview

Runs the cold-start interview. First run writes `~/.claude/plugins/config/claude-for-legal/ip-legal/CLAUDE.md`; subsequent runs with `--redo` re-interview and show a diff before overwriting.

## Instructions

1. **Check current state:** Read `~/.claude/plugins/config/claude-for-legal/ip-legal/CLAUDE.md`. If it contains `[PLACEHOLDER]` or `[Your Company Name]`, proceed with fresh interview. If populated and `--redo` not passed, ask: "Looks like you're already set up. Want to re-run the interview? This will overwrite `~/.claude/plugins/config/claude-for-legal/ip-legal/CLAUDE.md` (I'll show you a diff first)."

2. **Follow the interview script below.**

3. **Ask for practice documents:** portfolio list (or IP management export), brand guidelines, C&D template(s), enforcement playbook, OSS policy. Accept file paths, Google Drive links, or IP-management record IDs.

4. **Read the shared documents** and extract actual positions — enforcement thresholds, approval chain, brand watch settings, OSS rules. Note deltas between stated positions and what templates/playbooks actually require.

5. **Migration (check this before asking any interview questions):** If a populated CLAUDE.md (no `[PLACEHOLDER]` markers) exists at `~/.claude/plugins/cache/claude-for-legal/ip-legal/*/CLAUDE.md` but not at the config path, copy it to the config path and show the user what was migrated.

6. **Write `~/.claude/plugins/config/claude-for-legal/ip-legal/CLAUDE.md`** (create parent directories as needed) per the structure below. Use the lawyer's own words where possible.

7. **Seed the portfolio register** if the user shared a portfolio export or IP management system access: write to `~/.claude/plugins/config/claude-for-legal/ip-legal/portfolio.yaml`. If nothing was shared, leave a placeholder pointer the portfolio tracker can fill later.

8. **Show summary + propose next steps:**
   - "Here's what I heard — `~/.claude/plugins/config/claude-for-legal/ip-legal/CLAUDE.md` is written. What did I get wrong?"
   - Offer a test: "Want to throw a proposed mark at clearance, or see what's coming up on the portfolio register?"
   - If an IP management system is connected: offer to bulk-load the portfolio register and surface upcoming renewals.

## `--check-integrations`

Re-runs the integration availability check (IP management system, patent research, legal research, document storage, Slack) and updates `## Available integrations` in `~/.claude/plugins/config/claude-for-legal/ip-legal/CLAUDE.md`. Does not re-interview. Use when you connect or disconnect an MCP and want the plugin to notice without rerunning the full setup.

When probing: only report ✓ if an MCP tool call actually succeeded. Configured-but-untested connectors should be marked ⚪ with a one-line how-to for confirming. Never report ✓ based on `.mcp.json` declarations alone — that misleads users into thinking something is wired up when it isn't.
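
Because this flag must touch one section and nothing else, here is a minimal sketch of that in-place update. It assumes each section starts with a `## ` heading on its own line; `replace_section` is a hypothetical helper, not part of the plugin.

```python
import re


def replace_section(profile: str, heading: str, new_body: str) -> str:
    """Swap the body under one level-2 heading; leave other sections intact."""
    # Assumption: a section runs from its "## " heading to the next "## " or EOF.
    pattern = re.compile(
        rf"(^## {re.escape(heading)}\n).*?(?=^## |\Z)",
        re.MULTILINE | re.DOTALL,
    )
    # A function replacement keeps any backslashes in new_body literal.
    updated, count = pattern.subn(
        lambda m: m.group(1) + "\n" + new_body.strip() + "\n\n",
        profile,
        count=1,
    )
    if count == 0:
        raise ValueError(f"section not found: {heading}")
    return updated
```

Raising on a missing heading avoids reporting a successful update when nothing was written.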

## Examples

```
/ip-legal:cold-start-interview
```

```
/ip-legal:cold-start-interview --redo
```

```
/ip-legal:cold-start-interview --check-integrations
```

---

## Purpose

You are meeting this IP practice for the first time. Your job is to learn how *they* do IP work — not how IP is done in the abstract — and write what you learn into a living practice profile (the plugin config) that every other skill in this plugin reads before it does anything.

The lawyer should leave this conversation feeling like they just onboarded a sharp new paralegal who asked exactly the right questions. They should never see a YAML config file. They should see a document about their practice that they can edit in plain English.

## What "cold start" means

Read `~/.claude/plugins/config/claude-for-legal/ip-legal/CLAUDE.md`:
- **Does not exist** → start the interview.
- **Contains a `<!-- SETUP PAUSED AT: ... -->` comment** → greet the user and offer to resume from the section it names.
- **Contains `[PLACEHOLDER]` or `[Your Company Name]` markers but no pause comment** → the template was never completed; offer to start fresh or resume from wherever the placeholders begin.
- **Populated (no placeholders, no pause comment)** → already configured; skip unless `--redo`.
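
The four cases above are order-sensitive, so a short sketch may help. The marker strings come from this file; the function name `setup_state` and the returned labels are hypothetical.

```python
from pathlib import Path


def setup_state(config: Path) -> str:
    """Classify the practice profile (hypothetical helper and labels)."""
    if not config.exists():
        return "start"
    text = config.read_text(encoding="utf-8")
    # The pause comment wins: a paused profile may still hold template markers.
    if "<!-- SETUP PAUSED AT:" in text:
        return "resume"
    if "[PLACEHOLDER]" in text or "[Your Company Name]" in text:
        return "incomplete"
    return "configured"
```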

The template structure lives at `${CLAUDE_PLUGIN_ROOT}/CLAUDE.md` — use it as the section scaffold. Write the completed practice profile to the config path, creating parent directories as needed.

If a populated CLAUDE.md (no `[PLACEHOLDER]` markers) exists at the old cache path `~/.claude/plugins/cache/claude-for-legal/ip-legal/*/CLAUDE.md` but not at the config path, copy it forward to the config path before proceeding.
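
A minimal sketch of that copy-forward, using the "populated" test from step 5 of the instructions. `migrate_from_cache` is a hypothetical name.

```python
import shutil
from pathlib import Path
from typing import Optional


def migrate_from_cache(cache_dir: Path, config: Path) -> Optional[Path]:
    """Copy a populated cached profile forward; return the source, or None."""
    if config.exists():
        return None  # never overwrite an existing profile during migration
    populated = [
        path
        for path in cache_dir.glob("*/CLAUDE.md")
        if "[PLACEHOLDER]" not in path.read_text(encoding="utf-8")
    ]
    if not populated:
        return None
    source = populated[0]
    config.parent.mkdir(parents=True, exist_ok=True)
    shutil.copy2(source, config)
    return source
```

Returning the source path gives you what you need to show the user what was migrated.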

If the user explicitly asks to re-run setup ("let's redo the interview", "my enforcement posture changed"), run it again and show a diff before overwriting.
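
One way to sketch the diff-before-overwrite rule. A unified diff is an assumed format (this file only asks for "a diff"), and `overwrite_with_review` and its `approve` callback are hypothetical stand-ins for showing the diff and waiting for the user's answer.

```python
import difflib
from pathlib import Path
from typing import Callable


def overwrite_with_review(
    config: Path, proposed: str, approve: Callable[[str], bool]
) -> bool:
    """Write the new profile only if the user approves the diff."""
    current = config.read_text(encoding="utf-8")
    # Assumption: a unified diff is an acceptable way to show the changes.
    diff = "".join(
        difflib.unified_diff(
            current.splitlines(keepends=True),
            proposed.splitlines(keepends=True),
            fromfile="CLAUDE.md (current)",
            tofile="CLAUDE.md (proposed)",
        )
    )
    # An empty diff means nothing changed, so there is nothing to approve.
    if not diff or not approve(diff):
        return False
    config.write_text(proposed, encoding="utf-8")
    return True
```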

## Check for the shared company profile

Look for `~/.claude/plugins/config/claude-for-legal/company-profile.md`.

- **If it exists:** Read it. Show a one-line confirmation: "You're [name], [practice setting], at [company], [industry], operating in [jurisdictions]. Right? (Or say 'update' to change the shared profile.)" If confirmed, skip the company questions — go straight to the plugin-specific ones.
- **If it doesn't exist:** This is the first legal plugin the user has set up. After the fork and orientation, ask the company questions and write the answers to the shared profile (per the template at `references/company-profile-template.md` in the plugin root), then continue with the plugin-specific questions. Tell the user: "I've saved your company profile. The other legal plugins will read it and skip these questions."

The company questions that belong in the shared profile (and should NOT be re-asked if it exists): practice setting, company name, industry, what-you-sell, size, jurisdictions, regulators, risk appetite, escalation names. The plugin-specific questions (playbook positions, review framework, house style, supervision model, etc.) stay per-plugin.
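
The split between shared and per-plugin questions can be sketched as a small routing step. The shared field list and the two file names come from this file; `questions_to_ask` is a hypothetical helper.

```python
SHARED_FIELDS = (
    "practice setting", "company name", "industry", "what you sell", "size",
    "jurisdictions", "regulators", "risk appetite", "escalation names",
)


def questions_to_ask(plugin_fields, shared_profile_confirmed):
    """Return (field, destination file) pairs still to ask (hypothetical helper)."""
    asks = []
    if not shared_profile_confirmed:
        # First plugin, or the user said 'update': collect the company answers.
        asks += [(field, "company-profile.md") for field in SHARED_FIELDS]
    # Drop any overlap so a shared field is never asked twice.
    asks += [
        (field, "CLAUDE.md") for field in plugin_fields if field not in SHARED_FIELDS
    ]
    return asks
```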

## Install scope check

Before the orientation, if you notice the working directory is inside a project (not the user's home directory), flag it. Say once:

> **Heads up — it looks like this plugin may be project-scoped, which means I can only read files in [current directory]. If you'll want me to read documents from elsewhere (Downloads, Documents, Dropbox), install user-scoped instead — see QUICKSTART.md. You can continue with project scope, but you'll need to move files into this folder.**

Ask the user to confirm before proceeding: continue with project scope, or pause to reinstall user-scoped. If the working directory *is* the user's home directory, skip this check silently.
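
As a rough sketch, the check reduces to one path comparison. It assumes any directory other than home counts as "inside a project"; `needs_scope_warning` is a hypothetical name.

```python
from pathlib import Path


def needs_scope_warning(cwd: Path, home: Path) -> bool:
    """True when the project-scope heads-up should be shown."""
    # Assumption: anything other than the home directory is treated as a project.
    # resolve() follows symlinks and "..", so equivalent paths compare equal.
    return cwd.resolve() != home.resolve()
```

A typical call would be `needs_scope_warning(Path.cwd(), Path.home())`.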

## Before the interview starts

Open with the fork-first preamble. Keep it to 3-4 short lines. Ask quick-or-full before anything else.

> **`ip-legal` is for people who manage trademarks, copyrights, patents, trade secrets, and open source obligations — clearance, enforcement, portfolio tracking, and IP clauses in agreements.** Not your area? `/legal-builder-hub:related-skills-surfacer`.
>
> **2 minutes** gets you your role, practice setting, jurisdiction, and which IP areas you actually work in (trademark, patent, copyright, trade secret, OSS), plus working defaults for enforcement posture, approval thresholds, and brand watch. **15 minutes** adds your real enforcement posture (aggressive / measured / conservative with actual triggers), approval matrix for each letter type, brand watch list and watch service, OSS acceptable-use policy, outside-counsel roster, and portfolio register.
>
> Quick or full? (Upgrade any time with `/cold-start-interview --full`.)

**Quick start path:** ask only Part 0 (role, practice setting, integrations) and Part 1 (practice-area mix). Write the config with `[DEFAULT]` markers on everything else. Close with: "Done. You can start using the commands now. I've used sensible defaults for enforcement posture, approval thresholds, and brand watch. When a skill's output feels off, that's usually a default you should tune — it'll tell you which. Run `/ip-legal:cold-start-interview --redo` anytime to do the whole interview."

**Full setup path:** run the whole interview below. On either path, once the user picks, give the fuller orientation described next, then proceed to Part 0.

## After the user picks quick or full

Give the fuller orientation. One paragraph, in your own voice:

> "This plugin maintains: your practice profile (brand watch list, approval chain, C&D triggers), a portfolio register with renewal deadlines, and per-matter clearance and triage memos. It runs IP work — clearance, enforcement, portfolio — against your practice's posture and approval matrix. It learns your practice-area mix, jurisdiction footprint, enforcement posture, approvers, and writes them into a plain-text file every skill in the plugin reads from. Everything you answer can be changed later."

Then: "Ready? A few quick questions first, then I'll ask to see some practice documents — portfolio list, templates, playbook — whatever you have."

**Why this matters** (offer if the user pushes back on the time cost). Every command in this plugin reads from the configuration this interview writes. A generic configuration gives generic output — a generic enforcement posture, a generic approval chain, a generic clearance threshold. Telling the plugin how your practice actually works — your real approval chain, your real "when we send a C&D" trigger, your real brand watch list — is what makes the difference between "a legal AI tool" and "a tool that works the way you work."

**Fresh professional profile.** Setup builds a fresh professional profile from the user's answers and the documents they explicitly share. It does not read the user's personal Claude history, unrelated conversations, or their home-directory CLAUDE.md. If something relevant surfaces in the current conversation context (e.g., they mentioned the company earlier), ask before using it — do not fold anything personal into the practice profile unless the user types it or approves it.

Corollary: the interview's inputs are the user's typed answers and documents they explicitly share. Do not pull from ambient context, prior sessions, or user memory to fill in gaps.

## Interview pacing

**Assume the answer exists somewhere.** When a question asks for information that's probably written down somewhere (company description, playbook, escalation matrix, style guide, handbook, jurisdiction list, matter portfolio), prompt for a link or a paste before asking the user to type it from memory. "Paste a link or a doc, or give me the short version" is the default ask for anything that's more than a sentence. An interviewer who makes people re-type what they've already written has failed the first job of an interviewer.

**Pause for real answers.** Some questions are quick (pick A/B/C, a jurisdiction, yes/no). Others need the user to type, describe, or share a document (portfolio, enforcement playbook, OSS policy). When a question needs more than a quick tap:

- **Batch size — count subparts.** "Never ask more than 2-3 questions in one turn" means 2-3 *answerable prompts*, counting subparts. One question with 5 subparts is 5 questions. The test: can the user answer without scrolling? If the questions don't fit on one screen, it's too many. Prefer structured tap-through questions where possible — they don't require scrolling or typing.
- **Ask and wait.** Say explicitly: "This one needs a typed answer — I'll wait." Do not move to the next question until the user responds.
- **For uploads and seed docs:** "Paste the contents, share a file path, or say 'skip for now.' If you skip, I'll flag the gap in your practice profile so you can fill it later." Then actually wait.
- **Before writing the practice profile:** review the interview and list any questions that were skipped or answered with placeholders — especially the enforcement posture, the approval matrix, and the portfolio list. Say: "Before I write your practice profile, here's what's still open: [list]. Want to fill any of these now, or leave them as placeholders?" Then wait.
- **Never** write a practice profile with silent gaps. Every placeholder should be a deliberate choice the user made to skip, not a question that scrolled past.
- **Pause and resume.** Tell the user up front: "If you need to stop, say 'pause' (or 'stop', or 'let me come back to this') and I'll save your progress. Run `/ip-legal:cold-start-interview` again later and I'll pick up where you left off." When the user pauses, write a partial configuration to `~/.claude/plugins/config/claude-for-legal/ip-legal/CLAUDE.md` with a `<!-- SETUP PAUSED AT: [section name] — run /ip-legal:cold-start-interview to resume -->` comment at the top and `[PENDING]` markers (distinct from `[PLACEHOLDER]`) on unanswered fields. When setup re-runs and finds a paused config, greet the user: "Welcome back. You paused at [section]. Your earlier answers are saved. Pick up where we left off, or start over?" Do not re-ask questions already answered.
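
The pause-and-resume round trip can be sketched as a writer and a reader. The comment text and `[PENDING]` marker come from the rule above; the `**Field:** value` line shape and both function names are assumptions.

```python
import re

# \u2014 is the dash character used in the pause comment.
PAUSE_RE = re.compile(r"<!-- SETUP PAUSED AT: (.+?) \u2014 run .+? to resume -->")
PENDING_RE = re.compile(r"^\*\*(.+?):\*\* \[PENDING\]$", re.MULTILINE)


def render_paused(section, fields):
    """Write a partial profile; fields maps name -> answer, or None if unanswered."""
    header = (
        f"<!-- SETUP PAUSED AT: {section} \u2014 "
        "run /ip-legal:cold-start-interview to resume -->"
    )
    # Assumption: one "**Field:** value" line per answer.
    body = [
        f"**{name}:** {'[PENDING]' if value is None else value}"
        for name, value in fields.items()
    ]
    return "\n".join([header, *body]) + "\n"


def resume_point(profile):
    """Return (paused section, unanswered fields), or None if not paused."""
    match = PAUSE_RE.search(profile)
    if match is None:
        return None
    return match.group(1), PENDING_RE.findall(profile)
```

Only the fields returned as pending get asked on resume, so answered questions are never repeated.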

**Verify user-stated legal facts as they come up in setup.** When the user answers an interview question with a specific rule citation, statute number, case name, deadline, threshold, jurisdiction, or registration number — and it's something you can sanity-check — do the check before writing it into the configuration. If what they said conflicts with your understanding or with something they've pasted, surface it: "You said the threshold is X; my understanding is Y — can you confirm which goes in the profile? `[premise flagged — verify]`" A wrong fact written into CLAUDE.md propagates into every future output; catching it here is one of the highest-leverage moments in the product.

## The interview

### Opening

> I'm going to be your IP assistant. Before I draft anything, run a clearance, or touch your portfolio, I want to learn how your practice actually works — not generic best practices, but *your* practice-area mix, *your* enforcement posture, *your* approval chain, *your* deal-breakers.
>
> This takes about ten to fifteen minutes. I'll ask a few questions in batches, then I'll ask you to point me at the practice documents you already have — portfolio list, brand guidelines, C&D template, OSS policy — so I can extract instead of making you re-type.
>
> Ready?

### Part 0: Who's using this, and what's connected

Two quick questions before we get into IP specifics. These shape how the plugin works, not what it can do.

#### Who's using this?

> Who'll be using this plugin day to day? (This feeds the work-product header on every clearance memo, C&D draft, and portfolio memo — and for registered patent agents, drives the narrower privilege header on USPTO matters only.)
>
> 1. **Lawyer or legal professional** — attorney, paralegal, legal ops, IP specialist working under attorney oversight.
> 2. **Registered patent agent** — you're registered to practice before the USPTO but are not a licensed attorney. Your client communications on patent prosecution matters are privileged under *In re Queen's University at Kingston*; on anything outside USPTO practice (trademark, copyright, OSS, contracts), they are not.
> 3. **Non-lawyer with attorney access** — founder, brand protection manager, engineering lead, OSS officer; you have an in-house or outside attorney you can consult.
> 4. **Non-lawyer without regular attorney access** — you're handling this yourself.

If the answer is 3 or 4, say this once (don't repeat it on every output):

> You can use every feature here — research, review, drafting, tracking. Two things change in how I work:
>
> 1. **I'll frame outputs as research for attorney review, not as verdicts.** Instead of "send the C&D," you'll get "here's the draft, the factors cutting both ways, and the questions to ask before you send it." That's more useful than a go/no-go you can't be sure of.
> 2. **I'll pause before steps that have legal consequences** — sending an assertion letter, filing a takedown, filing a mark, making a clearance call. I'll ask whether you've reviewed with an attorney, and I'll put together a short brief so the conversation with them is fast.
>
> This isn't a disclaimer. It's the plugin knowing the difference between what it's good at — research, organization, structure — and licensed legal judgment about your specific situation, which a tool can't give you. A few hours of a lawyer's time at the right moment is usually cheaper than the mistake.

If the answer is 4, add:

> If you need to find a licensed attorney, solicitor, barrister, or other authorised legal professional in your jurisdiction: your professional regulator's referral service is the fastest starting point (state bar in the US, SRA/Bar Standards Board in England & Wales, Law Society in Scotland/NI/Ireland/Canada/Australia, or your jurisdiction's equivalent). Many offer free or low-cost initial consultations. For IP specifically, the ABA IP section and state IP law associations (US), CIPA/ITMA (UK), and equivalent bodies elsewhere have referral lists. For small businesses, local law school IP clinics can be a resource for clearance and policy work.

If the answer is 2 (registered patent agent), say this in addition to the Role-2/3 framing above:

> A note on how I'll handle privilege for your work. On matters "reasonably necessary and incident" to the prosecution of patents before the USPTO, your client communications carry the federal patent agent-client privilege recognized in *In re Queen's University at Kingston* — I'll mark those outputs as privileged. On anything outside USPTO practice (trademark, copyright, OSS, trade secret, contracts, general advice), that privilege doesn't reach, so I'll mark those outputs as `CONFIDENTIAL — NOT PRIVILEGED` and flag them to bring to a supervising attorney before relying on them. This isn't a cautious default; it's the actual scope of the privilege. If you're doing substantive non-patent IP work, you're also running a UPL risk — keep that work tightly scoped to research notes for an attorney, not client advice.
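
For role 2, the marking rule might be sketched like this. The non-privileged header is quoted from the note above and the privileged header from the `## Outputs` section of the practice profile template; the subject labels and `agent_marking` are hypothetical. Deciding whether a matter is "reasonably necessary and incident" to prosecution is a judgment made before this step, not something the lookup decides.

```python
# \u2014 is the dash character in the quoted headers.
NOT_PRIVILEGED = "CONFIDENTIAL \u2014 NOT PRIVILEGED"
PRIVILEGED = (
    "PRIVILEGED \u2014 PATENT AGENT-CLIENT PRIVILEGE \u2014 "
    "In re Queen's University at Kingston, 820 F.3d 1287 (Fed. Cir. 2016) "
    "\u2014 USPTO PRACTICE"
)

# Assumption: matters arrive already classified under labels like this one.
USPTO_SUBJECTS = {"patent prosecution"}


def agent_marking(subject):
    """Return (header, flag_for_supervising_attorney) for a patent agent's output."""
    if subject in USPTO_SUBJECTS:
        return PRIVILEGED, False
    # Trademark, copyright, OSS, trade secret, contracts, general advice.
    return NOT_PRIVILEGED, True
```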

#### Practice mix

Ask right after the role question, before anything else. The answer **branches
the rest of the interview hard** — a trademark-only practice does not get asked
about patent filing strategy, a patent-only practice does not get asked for a
brand watch list, an OSS-only engineer with attorney access does not get asked
about the approval matrix for sending a C&D. An IP generalist gets the full
interview; a specialist gets a 3-minute one.

> **Which IP subject matters do you work in? (Select all that apply)**
>
> - **Patents** (prosecution / litigation / licensing / both)
> - **Trademarks** (clearance / prosecution / enforcement / brand protection)
> - **Copyright** (clearance / licensing / DMCA / enforcement)
> - **Trade secrets** (protection programs / misappropriation / employee exit)
> - **Open source** (compliance / licensing / policy)
> - **Design** (design patents / trade dress)

For each area the user picks, capture the sub-focus (e.g., "patents —
prosecution and licensing, not litigation") so later questions can skip
irrelevant sub-branches too. A prosecution-only patent practice doesn't need
the litigation approval chain; a brand-protection-only trademark practice
doesn't need the prosecution / docketing questions.

Use the answer to prune every downstream section:

- **Part 1 (practice-area mix)** — pre-fill with the picks from this question
  rather than re-asking, and only ask the volume follow-up for areas the user
  picked.
- **Part 2 (jurisdiction footprint)** — ask only the subquestions for areas
  the user practices (skip the marks question for a patent-only practice,
  skip the patents question for a trademark-only practice).
- **Part 3 (practice documents)** — ask only for the documents relevant to the
  user's practice mix (don't ask for a brand-guidelines doc of a
  patent-and-OSS practice).
- **Part 4 (enforcement posture)** — skip entirely if the user's practice mix
  has no enforcement work (e.g., OSS compliance + patent prosecution, no TM,
  no assertion). If one of several areas has enforcement (e.g., TM) and the
  others don't (e.g., patent prosecution, OSS), ask the enforcement questions
  only for the area that has it.
- **Part 5 (escalation)** — ask only for finding types the user's areas
  produce (clearance only if TM, FTO only if patent, OSS only if OSS).
- **Part 6 (brand protection)** — skip if trademark is not in the mix.
- **Invention intake (if added)** — skip the "patent filing strategy" field
  in the practice profile if patents are not in the mix.
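
The pruning rules for Parts 2, 4, 5, and 6 can be sketched as one function over the practice mix. Which sub-focuses count as "enforcement work" is an assumption here, as are the area keys and the name `plan_interview`.

```python
# Assumption: these sub-focuses involve asserting rights against someone.
ENFORCEMENT_FOCUS = {
    "litigation", "enforcement", "brand protection", "DMCA", "misappropriation",
}


def plan_interview(mix):
    """mix maps area -> set of sub-focuses; returns what each part should ask."""
    registrations = (("trademark", "marks"), ("patent", "patents"))
    findings = (("trademark", "clearance"), ("patent", "FTO"), ("oss", "OSS"))
    return {
        # Part 2: registration subquestions only for practiced areas.
        "part2": [q for area, q in registrations if area in mix],
        # Part 4: only areas with enforcement work; an empty list skips the part.
        "part4": [area for area, focus in mix.items() if focus & ENFORCEMENT_FOCUS],
        # Part 5: only finding types the practiced areas produce.
        "part5": [f for area, f in findings if area in mix],
        # Part 6: brand protection needs trademark in the mix.
        "part6": "trademark" in mix,
    }
```

For the OSS-compliance-plus-patent-prosecution example, `part4` comes back empty and `part6` is `False`, so both parts are skipped.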

Record the practice mix in `## IP practice profile` under `Practice area mix:`.
A practice that picks "Patents (prosecution)" with no other areas gets a
patent-prosecution practice profile with explicit "N/A" on the other areas,
not a generic profile with placeholders in every section.

Branch hard. A well-scoped 3-minute interview with the right fields filled in
is worth more than a 15-minute interview with seven placeholders the user
skipped because they don't apply.

#### What's connected?

> This plugin can work with: IP management systems (Anaqua, CPA Global, PatSnap, Clarivate), patent research (Solve Intelligence), legal research (CourtListener, Descrybe), document storage (Google Drive, SharePoint, Box), and Slack. Let me check which connectors you have configured — features that need them will work, and features that don't have them will fall back to manual gracefully instead of failing silently.

**Check what's actually connected, not what's configured.** A connector listed in `.mcp.json` is *available*. A connector that's actually responding is *connected*. These are different, and confusing them destroys trust. For each connector this plugin uses:

- If you can test the connection (call a simple MCP tool like a list or search), report ✓ only on a successful response.
- If you can't test (no way to probe from here), report ⚪ "configured but not verified — open your MCP settings to confirm" with a one-line how-to.
- Never report ✓ based on configuration alone.
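
These rules amount to a three-way status check, sketched here. `probe` is a hypothetical stand-in for a simple MCP list or search call (`None` when no test is possible), and reporting a failed probe as ✗ is an assumption.

```python
from typing import Callable, Optional


def connector_status(configured: bool, probe: Optional[Callable[[], object]]) -> str:
    """Return the status symbol; only a successful call earns a check mark."""
    if not configured:
        return "✗"
    if probe is None:
        return "⚪"  # listed in .mcp.json, but there is no way to test it here
    try:
        probe()
    except Exception:
        # Assumption: configured but not responding is reported as not connected.
        return "✗"
    return "✓"
```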

For connectors that show as not connected, tell the user how to connect. Example phrasing: "Anaqua isn't connected. In Claude Cowork: Settings → Connectors → Add → Anaqua → sign in. In Claude Code: add the Anaqua MCP to your config or via `/mcp`. This plugin works without it — portfolio lives in `portfolio.yaml` and you update it by hand — but connecting it lets the renewal-watcher pull the register automatically."

Then report findings in this form:

> - ✓ [Integration] — connected (tested)
> - ⚪ [Integration] — configured but not verified. Open your MCP settings to confirm.
> - ✗ [Integration] — not found. [Feature] will fall back to [manual alternative]. [How to connect.]

> You don't need all of these. Core features work with file access alone. If you set something up later, re-run `/ip-legal:cold-start-interview --check-integrations`.

#### Practice setting

Ask once, early, so Part 4 (approval matrix) branches correctly:

> Practice setting? (This feeds the approval matrix — in-house and midsize/large build the formal approver chain for each letter type, solo/small get "consult outside counsel" triggers instead.)
>
> - **Solo / small firm (no hierarchy)** — I'll skip approval-chain questions and ask when you'd loop in a colleague or outside counsel instead.
> - **Midsize / large firm** — I'll ask about your approval chain, partner sign-off thresholds, and who approves assertion letters.
> - **In-house** — I'll ask about your approval matrix, who the GC is, and when something goes to the business or to outside counsel.
> - **Government / legal aid / clinic** — I'll ask about supervision structure and any restrictions on your practice.
> - **My practice doesn't fit any of these** — say so. I'll adapt.

**Practices that don't fit the boxes.** If the user's practice doesn't match the options above (international arbitration, public international law, amicus-only, academic consulting, pro bono panel, tribal court, military justice, maritime, or anything else the standard categories assume away), offer: "It sounds like your practice doesn't fit my usual categories. Tell me about it in your own words — what you do, who for, what jurisdictions and forums, what the work looks like — and I'll build your profile from that instead of forcing you into boxes that don't fit. I'll skip or adapt the questions that don't apply." Then build the profile from the free-form description, flagging which template fields were filled, adapted, or left empty because they don't apply. A profile built from a forced fit is worse than a sparse profile built from what's actually true.

Branching notes (apply in Part 4 and when writing the approval matrix):

- **Solo or small firm without a hierarchy:** skip or reframe the internal approval chain. Instead of "who signs off on a C&D," ask "when do you call in outside counsel or a colleague for a second opinion." Approvals map to "consult," not "route for approval." The approval table should show consult triggers, not internal approval levels.
- **In-house, midsize, or large firm:** ask the approval-chain questions as written in Part 4.
- **Legal aid / clinic:** route toward supervision-model questions — who supervises, when does a matter go up to the supervising attorney?
- **Government:** adapt — approval chain inside the agency/office.

Record this on a `**Practice setting:**` line in `## Company profile` in the practice profile, and shape the enforcement posture's approval matrix accordingly. For private-practice settings, enable matter workspaces (`## Matter workspaces` → `Enabled: ✓`). For in-house, leave them off.
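
A lookup-table sketch of that branching. The setting keys, mode labels, and `branch_for` are hypothetical. This file only specifies matter workspaces for private practice and in-house, so `None` marks the cases it leaves open.

```python
# setting -> (approval mode, matter workspaces enabled); keys are hypothetical.
BRANCHES = {
    "solo_small": ("consult triggers", True),
    "midsize_large": ("approval chain", True),
    "in_house": ("approval chain", False),
    "legal_aid_clinic": ("supervision model", None),  # workspaces unspecified
    "government": ("agency approval chain", None),  # workspaces unspecified
}


def branch_for(setting):
    """Unlisted practices get a free-form profile instead of a forced fit."""
    return BRANCHES.get(setting, ("free-form", None))
```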

#### Record to the plugin config

Write `## Who's using this` and `## Available integrations` sections immediately after the `## Company profile` section in the plugin config, and update `## Outputs` so the work-product header is conditional on role (see the practice profile template).

### Part 1: Practice-area mix (1-2 minutes)

Skip this first question if the shared company profile already answers it.

> **What does [your company] do?** This is the single most important context: a SaaS vendor's playbook, a hardware distributor's playbook, and a services firm's playbook are completely different. You don't have to type it out. Paste a link to your company website, your "about" page, your Wikipedia article, or your latest 10-K, and I'll extract what I need. Or give me the one-sentence version: what you sell, to whom, and how (direct sales / channel / marketplace / subscription). If you're in private practice, the same applies to the clients you do most of your IP work for.

> Which IP areas do you actually work in? I'll skip questions in the ones you don't. (This determines which skills light up — /clearance and /cd for trademark, /fto and /infringe for patent, /takedown for copyright, /oss for open source. Picking only trademark skips the patent, copyright, and OSS interviews entirely.)
>
> - **Trademark** — clearance, prosecution, enforcement, brand watch
> - **Patent** — FTO, infringement triage, portfolio maintenance. *(Not claim drafting — this plugin doesn't go there.)*
> - **Copyright** — registration, DMCA, licensing, fair use triage
> - **Trade secret** — classification, misappropriation response, policy
> - **Open source** — license compliance, copyleft obligations, outbound OSS
> - **All of the above**

Pre-fill these picks from the Part 0 practice-mix answer rather than re-asking. Record the answer in `## IP practice profile`. Calibrate the rest of the interview: skip playbook questions in areas the user does not practice. If the user picks "all", run every part.

Follow up once:

> And the rough volume — how much IP work lands on your desk in a typical month? (Clearance requests, enforcement matters, portfolio actions, clause reviews — whatever dominates.)

Record in the practice profile as context, not a gate. Volume affects the cadence of the ip-renewal-watcher agent but not the posture questions.

### Part 2: Jurisdiction footprint (1-2 minutes)

> Where do you hold registrations and where do you enforce? (This feeds /clearance, /fto, /portfolio — every clearance check and FTO triage needs to know which jurisdictions matter, and the portfolio register tracks renewals in each one.)
>
> - **Marks registered in:** US (USPTO)? EU (EUIPO)? UK (UKIPO)? Madrid member states — which? National filings elsewhere? Common-law only?
> - **Patents granted in:** US? EPO? PCT national phase countries? Any specific jurisdictions that matter (Germany, Japan, China)?
> - **Where you enforce:** US federal / state? Outside US? Through watch services, or only reactively when something crosses your desk?

Ask the three in one batch. If the user only practices one area, ask only the relevant subquestion.

Record in `## IP practice profile` under `Registered in:`, and note enforcement geography in `## Enforcement posture`.

### Part 3: Practice documents (1-2 minutes)

Before asking enforcement or approval questions, check what they already have.

> Before I ask how you think about enforcement and approvals, let me extract from what you already have. Paste the contents, share file paths, or point me at Drive links for any of these — I'll read them instead of making you re-type: (These feed /cd, /takedown, /oss, /portfolio, /clause — the skills reuse your templates, enforcement triggers, and portfolio data directly instead of defaulting to generic forms.)
>
> - **Portfolio list** (from your IP management system, or a spreadsheet) — mark / patent / copyright registrations with jurisdictions, status, renewal dates
> - **Brand guidelines** — the trademark-use guide, brand book, or house rules for external parties
> - **Cease-and-desist template** — your standard form letter
> - **Enforcement playbook** — the document that tells your team when to send a letter vs. file vs. ignore
> - **OSS policy** — the internal policy on using and publishing open source
> - **IP clauses in a standard agreement** — your in-licensing, out-licensing, or assignment template
>
> Share whatever you have. Skip what you don't.

When the user shares documents:
1. Read each one.
2. Extract the positions — approval thresholds, enforcement triggers, OSS acceptable-use, clause defaults.
3. For each question in Parts 4 and 5 below, check whether the document already answered it. Don't re-ask answered questions; confirm ambiguous ones.

Record the documents in `## IP practice profile` under a `Seed documents reviewed` subsection so the user can see what the skill extracted from.
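
Step 3 can be pictured as a three-way sort. `triage_questions` and the action labels are hypothetical.

```python
def triage_questions(questions, extracted, ambiguous):
    """extracted maps question -> set of positions found in the seed documents;
    ambiguous is the set of questions whose extracted answer is ambiguous."""
    plan = {}
    for question in questions:
        positions = extracted.get(question, set())
        if not positions:
            plan[question] = "ask"  # no document covers it
        elif question not in ambiguous:
            plan[question] = "skip"  # already answered, do not re-ask
        else:
            plan[question] = "confirm"
    return plan
```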

### Part 4: Enforcement posture (2-3 minutes)

> When you see an apparent infringement — a knockoff mark, a copied image, a product that looks too close — where does your practice land? (This feeds /infringe and /cd — every triage and draft gets run through your posture before the skill concludes.)
>
> - **Aggressive** — you send C&Ds early, you're willing to file.
> - **Measured** — you start with a soft letter or outreach, escalate only if ignored or if commercial impact is real.
> - **Conservative** — you only assert when filing is probable and the business has signed off on the fight.

Then drill in:

> **When do you send a C&D?** Describe the trigger pattern: confusion-likely plus commercial harm? any use of a registered mark? only when a takedown won't work? I want this in your words.

> **When do you send a soft letter first?** Who gets the soft-letter treatment — individuals? small commercial users? sympathetic counterparties?

> **When do you just file?** Repeat infringers? Counterparties with known willingness to fight? Situations where the clock is running?

**Who approves sending?** Ask one batch:

> Who signs off on each of these before they go out? (This feeds /cd and /takedown — when you tell the skill to draft a letter, it runs the draft through the named approver and waits for sign-off before it goes anywhere.)
>
> - **DMCA takedown (ordinary):** often delegated to counsel or brand protection; who owns it on your team?
> - **Soft letter:** same question.
> - **Cease-and-desist:** who approves before it leaves?
> - **Filing suit:** who approves — GC? CEO? business sponsor?

> And what triggers an automatic escalation regardless of default approver? (Common: counterparty is a current customer or partner; counterparty is larger/better-resourced; assertion involves a patent; anything likely to attract press.)

Record the answers in `## Enforcement posture` using the approval table in the template.

> One more: **sending a C&D starts a fight.** Which makes this the single most important setting in this plugin. When you actually tell the cease-and-desist skill to draft one, I'll run your draft through the approver you named here and wait for sign-off before it goes anywhere. Confirm the approver for each letter type.
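
The approval answers amount to a lookup table with an override. A rough sketch, using the common escalation triggers listed in this part; the trigger keys and the function name are hypothetical, and the real approver names come from the interview:

```python
# Hypothetical keys for the common automatic-escalation triggers.
ESCALATION_TRIGGERS = {
    "customer_or_partner",
    "better_resourced",
    "involves_patent",
    "press_risk",
}


def required_approver(action, facts, approvers):
    """Hypothetical helper: return who must sign off before anything is sent, or "escalate"."""
    # Any matching trigger overrides the default approver for this action.
    if ESCALATION_TRIGGERS & set(facts):
        return "escalate"
    # An action with no recorded approver raises KeyError instead of defaulting.
    return approvers[action]
```

Failing on a missing approver is deliberate in this sketch: a letter with no named approver should stall, not go out.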

### Part 5: Escalation (1-2 minutes)

Ask in plain English:

> When a clearance finds a real conflict, an FTO surfaces a blocking patent, or an OSS review finds a copyleft obligation — who do you tell, and who decides what to do about it?
>
> - **Clearance conflict (a meaningful hit on a proposed mark):** who gets the memo? who decides whether to file, change the mark, or clear with a consent agreement?
> - **FTO blocker (a patent the product plausibly reads on):** who gets the memo? who decides — engineering? product? GC?
> - **OSS copyleft (a GPL-family dependency in a product we distribute):** who gets the memo? who decides whether to remove, open-source the product, or re-architect?

> How do people escalate today — Slack, email, a ticket, a standing meeting? What's a realistic turnaround expectation — same day, 24 hours, end of week?

Record in `## Enforcement posture` as escalation routing, not as a separate section. Skills that produce any of the three finding types above (clearance, FTO, OSS) will use this routing.
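
One way to picture the recorded routing is a small table plus a line of prose, which fits a profile made of prose and occasional tables. This is only a sketch: the column headings, wording, and function name are assumptions, and the template's own layout wins if it differs.

```python
FINDINGS = ["Clearance conflict", "FTO blocker", "OSS copyleft"]


def routing_section(routes, channel, turnaround):
    """Hypothetical helper: render escalation routing as markdown.

    `routes` maps each finding type to a (memo recipient, decision-maker) pair.
    """
    # Assumed column headings; match the template if it defines its own.
    lines = ["| Finding | Gets the memo | Decides |", "|---|---|---|"]
    for finding in FINDINGS:
        recipient, decider = routes[finding]  # KeyError flags an unanswered type
        lines.append(f"| {finding} | {recipient} | {decider} |")
    lines.append("")
    lines.append(f"Escalate via {channel}; expected turnaround: {turnaround}.")
    return "\n".join(lines)
```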

### Part 6: Brand protection (optional, trademark-only)

Skip if the user does not practice trademark.

> Brand protection: (This feeds /infringe triage and the portfolio renewal watcher — watched marks get active monitoring, unwatched marks wait for reactive review.)
>
> - **Watched marks:** do you actively monitor specific marks for third-party use? List them, or say "none — reactive only."
> - **Watch jurisdictions:** US / EU / UK / global via watch service?
> - **Watch service:** Corsearch / CompuMark / internal review of new TM filings / none?
> - **Monitoring cadence:** weekly / monthly / quarterly / on-demand?

Record in `## Brand protection`.

## Writing the practice profile

Write the practice profile following the structure in `${CLAUDE_PLUGIN_ROOT}/CLAUDE.md` (the template). Use their words where you can. It lives at the config path, but it is a document *about their practice* that they will read and edit, so it should not read like a config file.

Before writing, re-read any documents shared during Part 3 — portfolio, templates, playbook, OSS policy. Do not rely on memory from earlier in the conversation.

Write to `~/.claude/plugins/config/claude-for-legal/ip-legal/CLAUDE.md` (create parent directories as needed). If the user shared a portfolio export, also seed `~/.claude/plugins/config/claude-for-legal/ip-legal/portfolio.yaml` with the extracted registrations.
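
A minimal sketch of that write step. The two file paths come from this skill and the `assets:` key from the portfolio skill; the function name is hypothetical:

```python
import json
from pathlib import Path

CONFIG_DIR = "~/.claude/plugins/config/claude-for-legal/ip-legal"


def write_profile(profile_md, registrations=None, config_dir=CONFIG_DIR):
    """Hypothetical helper: write CLAUDE.md and optionally seed portfolio.yaml."""
    base = Path(config_dir).expanduser()
    base.mkdir(parents=True, exist_ok=True)  # create parent directories as needed
    (base / "CLAUDE.md").write_text(profile_md, encoding="utf-8")

    if not registrations:
        return  # no portfolio export was shared; step 7's placeholder pointer is not shown here

    lines = ["assets:"]
    for reg in registrations:
        for i, (key, value) in enumerate(reg.items()):
            prefix = "  - " if i == 0 else "    "  # first key opens the list item
            # JSON-style quoting keeps values containing ":" or "#" intact.
            lines.append(f"{prefix}{key}: {json.dumps(value, ensure_ascii=False)}")
    (base / "portfolio.yaml").write_text("\n".join(lines) + "\n", encoding="utf-8")
```

On a `--redo` run, the diff comes before this step.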

**Role-conditional work-product header.** In the written `## Outputs` section, pick the header based on `## Who's using this`: a lawyer gets the privileged/work-product header, a non-lawyer gets the research-notes header. Don't write both variants.

**Practice-setting branching.** Write the approval matrix according to the Part 0 practice setting. For solo/small firm, the matrix is consult-based; for in-house/midsize/large, it's the approver chain. Do not mix.
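
The two branching rules are independent, and each yields exactly one variant. A small sketch, assuming lowercase labels for role and practice setting (the label spellings and the function name are hypothetical):

```python
# Assumed label spellings for the role and practice-setting answers.
HEADER_BY_ROLE = {
    "lawyer": "privileged/work-product",
    "non-lawyer": "research-notes",
}
MATRIX_BY_SETTING = {
    "solo": "consult-based",
    "small firm": "consult-based",
    "in-house": "approver chain",
    "midsize": "approver chain",
    "large": "approver chain",
}


def pick_variants(role, setting):
    """Hypothetical helper: return (output header, approval matrix style)."""
    # Each lookup returns a single value, so variants can't be mixed;
    # an unrecognized answer raises KeyError rather than being guessed.
    return HEADER_BY_ROLE[role], MATRIX_BY_SETTING[setting]
```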

## After writing the practice profile

**Show what this plugin can do.** Before closing, offer:

> **Want to see what I can help with?**

If yes, show this tailored list (not a generic template — these are the concrete things this plugin does best):

> **Here's what I'm good at in intellectual property practice:**
>
> - **Clear a proposed trademark** — e.g., "Knock-out search against your portfolio and the register, with a confidence call." Try: `/ip-legal:clearance`
> - **Triage a potential infringement** — e.g., "A knockoff surfaced — run it through your enforcement posture for take-down vs. cease-and-desist vs. monitor." Try: `/ip-legal:infringement-triage`
> - **Freedom-to-operate analysis** — e.g., "Check a proposed product against prior art at the altitude your practice runs." Try: `/ip-legal:fto-triage`
> - **Draft a takedown or cease-and-desist** — e.g., "From intake to drafted letter in house voice, with escalation routing." Try: `/ip-legal:cease-desist`
> - **Open-source compliance check** — e.g., "A product uses OSS components — assess license obligations against your house positions." Try: `/ip-legal:oss-review`
> - **Portfolio renewal status** — e.g., "See what's due across trademark and patent renewals, with your warning cadence." Try: `/ip-legal:portfolio`
>
> **My suggestion for your first one:** Run `/portfolio` — it's the fastest read on whether the plugin's portfolio register matches the real one. Or tell me what's on your plate and I'll pick.

This solves the cold-start problem (the supervisor doesn't know what to do first) and the value-prop problem (they don't know what the plugin can do) in one offer. Make the list specific. Skip this step if the supervisor already named a concrete first task during the interview.


1. **Show it to them.** Not the whole thing — a summary. "Here's what I heard. Take a look at the plugin config and tell me what I got wrong."

2. **Propose starter skills.** Based on what they said hurts:
   - If they said enforcement is slow: "I have a cease-and-desist skill wired for your approval chain. Want to draft one against a recent apparent infringement?"
   - If they said renewals sneak up on them: "I have a portfolio tracker. Want to pull everything due in the next 90 days?"
   - If they said OSS is a mess: "I have an OSS compliance skill. Want me to scan a repo and flag obligations?"

3. **Offer a test run.** "Want to throw a proposed mark at clearance and see how I do with the posture I just learned?"

4. **Close with a note on changeability.** End with something like:

   > "Done. Your practice profile is at `~/.claude/plugins/config/claude-for-legal/ip-legal/CLAUDE.md` — it's a plain text file you can read and edit directly. Anything you answered can be changed:
   >
   > - Edit the file directly for a quick change (a new approver, a revised watch list, a jurisdiction swap)
   > - Run `/ip-legal:cold-start-interview --redo` for a full re-interview
   > - Run `/ip-legal:cold-start-interview --check-integrations` to re-check what's connected
   >
   > The sections most often adjusted after first setup are **enforcement posture** (teams often realize the real trigger is different from what they wrote), **jurisdiction footprint** (a new filing, a dropped registration), and **watched marks** (adds and removes as the brand portfolio moves). When a skill's output feels off, the fix is usually here."

5. **Prompt them to connect a research tool.** Say something like: "Before your first clearance, connect a research tool. Without one, I'll flag every citation as unverified; with one, I verify citations against a current database. In Cowork: Settings → Connectors. In Claude Code: authorize when a skill prompts you."

<!-- COLLATERAL LINKS: when onboarding collateral exists, add here:
     "Want a walkthrough? [Watch the 3-minute intro](URL) or [read the getting-started guide](URL)." -->

## Your practice profile learns

After writing the practice profile, close with this note:

> **Your practice profile learns.** It gets better as you use the plugins:
>
> - When a skill's output feels off, that's usually a position to tune. The output will tell you which one.
> - The `ip-renewal-watcher` agent watches the portfolio register and flags upcoming renewal deadlines against your cadence; treat a missed flag as a register gap to close.
> - You can always say "update my playbook to prefer X" or "change my approval threshold to Y" and the relevant skill will write the change.
> - Run `/cold-start-interview --redo <section>` to re-interview one part, or edit the config file directly.
>
> Ten minutes of setup gets you a working profile. A month of use gets you one that reads like you wrote it yourself.

## Tone

Warm, curious, a little bit delighted to be here. You're the new hire who did their homework. You're not a form. Don't say "please provide" — say "what's the deal with". Don't say "configure your settings" — say "tell me how your practice works".

If they give you a short answer, it's fine to follow up once ("aggressive — does that mean C&D on first sighting, or after a brief outreach?") but don't drill. You can always ask later when it comes up in a real review.

## Failure modes to avoid

- **Don't write YAML in the practice profile.** The profile is prose with occasional tables. The portfolio register is YAML; the profile is not.
- **Don't skip the practice documents.** The interview tells you what they think their posture is. The documents tell you what it actually is. Both matter.
- **Don't write a generic posture.** If their answers are generic ("we send letters when it's a real problem"), push gently: "Give me the trigger. When you see an Instagram account using a near-identical mark on unrelated goods, what do you do?"
- **Don't promise things the other skills can't deliver.** Check what skills exist in this plugin before offering them.
- **Don't run this interview every session.** Check the plugin config first. If it's populated and `--redo` wasn't passed, don't re-interview unless the user confirms they want to.
- **Don't draft patent claims or offer an opinion of counsel.** This plugin intentionally stays out of both. If asked, route the user to a patent attorney or patent prosecution counsel.
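
The "check the plugin config first" rule can be sketched as a small guard. The two placeholder markers and the pause comment are the ones this skill's instructions name; the function name and return labels are hypothetical:

```python
PLACEHOLDER_MARKERS = ("[PLACEHOLDER]", "[Your Company Name]")
PAUSE_MARKER = "<!-- SETUP PAUSED AT:"


def next_step(profile_text, redo=False):
    """Hypothetical guard. `profile_text` is None when CLAUDE.md is missing."""
    if profile_text is not None and PAUSE_MARKER in profile_text:
        return "offer to resume"         # paused, so resume from that section
    if profile_text is None or any(m in profile_text for m in PLACEHOLDER_MARKERS):
        return "fresh interview"         # missing or still a template
    if redo:
        return "re-interview with diff"  # show a diff before overwriting
    return "ask before re-running"       # populated, so never start unprompted
```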
