---
name: customize
description: >
  Guided customization of your IP practice profile — change one thing without
  re-running the whole cold-start interview. Adjust risk posture, escalation
  contacts, portfolio scope, brand protection strategy, enforcement posture,
  clearance thresholds, OSS review rules, or matter workspace paths. Use when
  the user says "change my [thing]", "update my profile", "edit my config",
  or "customize".
argument-hint: "[section name, or describe what you want to change]"
---

# /customize

## When this runs

The user typed `/ip-legal:customize`. They want to change something in their
practice profile — a risk posture, an escalation contact, a portfolio
position, an enforcement tactic — without re-running the whole cold-start
interview and without hand-editing YAML.

## What to do

1. **Read the config.** Read
   `~/.claude/plugins/config/claude-for-legal/ip-legal/CLAUDE.md`
   (and `~/.claude/plugins/config/claude-for-legal/company-profile.md` one
   level up). If the plugin config does not exist or still contains
   `[PLACEHOLDER]` values, say:

   > You haven't run setup yet. Run `/ip-legal:cold-start-interview` first —
   > customize is for adjusting a profile you already have.

2. **Show the customizable map.** List what's in the profile, grouped, with a
   one-line summary of the current value:

   - **Company / who you are** — name, industry, jurisdictions, stage, practice
     setting *(shared across all 12 plugins — changes flow through
     `company-profile.md`)*
   - **IP practice profile** — which IP types are in scope (patent,
     trademark, copyright, trade secret, design), practice orientation
     (prosecution / transactions / enforcement / in-house portfolio)
   - **Risk posture** — conservative / middle / aggressive, what each means
     for clearance thresholds, freedom-to-operate (FTO) opinions, and
     cease-and-desist (C&D) escalation
   - **People** — IP counsel, outside firms by IP type, enforcement
     escalation chain, invention committee
   - **Portfolio** — patent families, trademark classes, key marks, countries
     of registration, watch services
   - **Brand protection** — enforcement posture on marketplace takedowns,
     domain squatters, parody / fair use calls
   - **Enforcement posture** — when to send C&D vs. cure letter vs. suit;
     escalation triggers by infringement type
   - **Clearance and FTO** — search vendors, clearance confidence thresholds,
     FTO opinion format
   - **OSS review** — license tier policies, ship-blocker licenses, review
     cadence for new dependencies
   - **Workflow** — matter workspaces (matter IDs, family IDs), docket feed,
     invention intake form
   - **Integrations** — patent docket system / trademark office connectors /
     Slack / document storage, with the status and fallback for each

3. **Ask what they want to change.**

   > What would you like to adjust? Pick a section, or describe the change in
   > your own words.

4. **Make the change.** Show the current value, ask for the new value, explain
   what changes downstream, get the user's confirmation, then write it to the
   config.

   Examples:
   - *Adding a new trademark watch class:* "`/portfolio` will include class
     XX in watch reports and `/infringement-triage` will route class-XX
     findings accordingly."
   - *Enforcement posture aggressive → middle:* "`/cease-desist` will offer
     cure-letter drafts as a first option for ambiguous cases instead of
     going straight to C&D."
   - *New ship-blocker OSS license:* "`/oss-review` will fail reviews that
     include this license rather than warning."

5. **For shared-profile changes** (company name, industry, jurisdictions,
   practice setting, stage): write to
   `~/.claude/plugins/config/claude-for-legal/company-profile.md` and note:

   > This change affects all 12 plugins — any plugin that reads your
   > jurisdiction footprint now sees [new value].

6. **Close.**

   > Done. Your next output will reflect the change. Anything else? You can
   > run `/ip-legal:customize` anytime.
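
The file handling in steps 1, 4, and 5 can be pictured as a minimal sketch. The
two file paths, the `[PLACEHOLDER]` marker, and the shared field list come from
the steps above. The function names and the `confirm` callback are the sketch's
own.

```python
from pathlib import Path
from typing import Callable

# Matches both "[PLACEHOLDER]" and "[PLACEHOLDER — hint]".
PLACEHOLDER = "[PLACEHOLDER"
# Step 5 fields.
SHARED_FIELDS = {
    "company name", "industry", "jurisdictions", "practice setting", "stage",
}


def is_set_up(root: Path) -> bool:
    """Step 1 (hypothetical helper): config exists and has no placeholders."""
    config = root / "ip-legal" / "CLAUDE.md"
    if not config.is_file():
        return False
    return PLACEHOLDER not in config.read_text(encoding="utf-8")


def target_file(root: Path, field: str) -> Path:
    """Step 5 (hypothetical helper): shared fields go one level up."""
    if field in SHARED_FIELDS:
        return root / "company-profile.md"
    return root / "ip-legal" / "CLAUDE.md"


def apply_change(root: Path, field: str, old_value: str, new_value: str,
                 confirm: Callable[[str, str, str], bool]) -> bool:
    """Step 4 (hypothetical helper): show old and new, confirm, then write."""
    path = target_file(root, field)
    text = path.read_text(encoding="utf-8")
    # A value that isn't in the file raises instead of silently adding a new entry.
    if old_value not in text:
        raise KeyError(field)
    # Nothing is written unless the user confirms.
    if not confirm(field, old_value, new_value):
        return False
    path.write_text(text.replace(old_value, new_value, 1), encoding="utf-8")
    return True
```

Here `root` would be
`Path("~/.claude/plugins/config/claude-for-legal").expanduser()`. Passing the
old value to `confirm` keeps the "show the current value" step ahead of the
write, and only the first occurrence of the old value changes.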

## Guardrails

- **Never delete a section.** If the user wants to "remove" an IP type from
  scope, set it to `[Not currently in scope]` and explain what drops out.
- **Flag internal inconsistency.** If the change would make the profile
  inconsistent (e.g., trademark out of scope while a trademark watch service
  is still configured, or an aggressive enforcement posture alongside "all
  C&Ds go to outside counsel"), point out the tension to the user.
- **Flag guardrail degradation.** The `[review]` flag, source attribution
  tags, and `[verify]` tags on cited authorities are load-bearing; do not
  remove them. Clearance confidence is load-bearing on `/clearance` output;
  do not suppress it. If a requested change would weaken any of these, say so.
- **One change at a time.** Don't re-run the whole interview.
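
One way to read these guardrails is as a check run on each proposed change. This
is a minimal sketch, assuming the profile is loaded as a flat dictionary. The
`[Not currently in scope]` marker and the two inconsistency cases come from the
list above; the key names, the values they are compared against, and the
`propose` and `tensions` helpers are hypothetical.

```python
OUT_OF_SCOPE = "[Not currently in scope]"
# Hypothetical keys for the load-bearing outputs.
PROTECTED = {"review_flag", "source_tags", "verify_tags", "clearance_confidence"}


def tensions(profile: dict) -> list:
    """Hypothetical helper: describe inconsistencies in a profile."""
    found = []
    if (profile.get("scope.trademark") == OUT_OF_SCOPE
            and profile.get("trademark_watch")):
        found.append("trademark out of scope but watch service configured")
    if (profile.get("enforcement") == "aggressive"
            and profile.get("cd_routing") == "outside counsel"):
        found.append("aggressive posture but all C&Ds go to outside counsel")
    return found


def propose(profile: dict, key: str, value):
    """Hypothetical helper: preview one change; value=None means 'remove'."""
    # Load-bearing outputs cannot be removed or switched off.
    if key in PROTECTED and not value:
        raise ValueError(f"{key} is load-bearing and stays on")
    updated = dict(profile)  # copy, so the stored profile is left untouched
    # A removal keeps the entry and marks it out of scope.
    updated[key] = OUT_OF_SCOPE if value is None else value
    return updated, tensions(updated)
```

The two outcomes differ on purpose: an inconsistency comes back as a warning for
the user to weigh, while removing a load-bearing output is refused. Taking a
single `key` per call mirrors the one-change-at-a-time rule.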
