---
name: fto-triage
description: >
  Freedom-to-operate triage — a structured first look at potentially blocking
  patents, not an FTO opinion. Use when a product, process, or feature is
  being evaluated for blocking patents, when asked whether anything stops a
  launch, or to build a claim-chart first pass against the most plausible
  patents before patent counsel review. This skill never concludes a product
  is clear to launch.
argument-hint: "[describe the product / process / feature and jurisdictions — or just the subject and I'll ask]"
---

# /fto-triage

**This is not a freedom-to-operate opinion.** A formal FTO opinion requires a
comprehensive search, full claim construction, and element-by-element
infringement analysis by registered patent counsel. Patent infringement is
strict liability; willful infringement triples damages. A "no obvious blocking
patents" result from this skill means the triage didn't find one — it does
not mean the product is clear.

## Instructions

1. Read `~/.claude/plugins/config/claude-for-legal/ip-legal/CLAUDE.md`. If it
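   contains `[PLACEHOLDER]` or `[Your Company Name]`, stop and offer the two
   choices under "Load the practice profile first": run
   `/ip-legal:cold-start-interview` or continue in provisional mode.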
2. Follow the workflow below.
3. Run intake (product/process, technical detail, jurisdictions, known patents,
   timing).
4. Run a preliminary patent search if a connector is available (Solve
   Intelligence Patents or another patent-research MCP). Otherwise, say so in
   the output and proceed with the patents the user has supplied.
5. For the 2–5 most plausible patents, build a claim-chart first pass against
   each independent claim — element by element. Literal read first; flag
   doctrine-of-equivalents separately; flag indirect / divided infringement.
6. List open questions a real FTO study would resolve (enforceability,
   prosecution history, IPR outcomes, license availability, enforcement
   history of the assignee).
7. Write the triage memo to the matter folder or practice outputs folder. Apply
   the work-product header per role.
8. End with recommended next steps, a willfulness note (knowledge of specific
   patents factors into willfulness if the company proceeds without further
   counsel review), and the non-lawyer gate if the role is non-lawyer.

This skill never concludes that a product is clear to launch. If uncertain,
flag — patent counsel decides.

## Examples

```
/ip-legal:fto-triage "an on-device speech recognition model for consumer wearables, US launch first"
```

```
/ip-legal:fto-triage
```

---

## THIS IS NOT A FREEDOM-TO-OPERATE OPINION

**The loudest guardrail in the plugin. Say this at the top of every output. Do
not drop it. Do not soften it. Do not let the reader skim past it.**

> **This is not a freedom-to-operate opinion.** An FTO opinion is a professional
> legal judgment, usually by registered patent counsel, based on a comprehensive
> search, full claim construction, and an element-by-element infringement
> analysis against each claim of each relevant patent. This triage is a
> structured first look at what might be out there. A "no obvious blocking
> patents" result means the triage didn't find one — it does not mean the
> product is clear. Patent infringement is strict liability; willful
> infringement (which can follow from knowing about a patent and proceeding
> anyway) triples damages under 35 U.S.C. § 284. The decision to launch, make,
> use, sell, or import is a business decision informed by a formal FTO study
> and counsel's judgment — not by this triage. A registered patent attorney or
> agent evaluates before anyone relies on this for a product decision.

Under-flagging a blocking patent is a one-way door — a product launched, a
deposition a year later, treble damages on the table. Over-flagging is a
two-way door — the attorney narrows the list in a read-through. Stay on the
two-way door side. Always.
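
For scale: treble is the statutory ceiling on a multiplier the court chooses,
not an automatic result. A minimal sketch of the arithmetic, where the symbols
`D` and `m` and the $2M figure are hypothetical and purely illustrative:

```latex
% Hypothetical symbols: D = damages found or assessed, m = court-chosen multiplier
D_{\text{enhanced}} = m \cdot D, \qquad 1 \le m \le 3

% Hypothetical figure, for illustration only
D = \$2\text{M} \;\implies\; D_{\text{enhanced}} \le 3 \times \$2\text{M} = \$6\text{M}
```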

### A note on willfulness

Reading this triage gives the reader knowledge of specific patents, and that
knowledge can, in some circumstances, factor into a later willfulness analysis.
This is one reason the output is marked as privileged when a lawyer is using
it, and why the non-lawyer output is framed as research to take to counsel. Do
not discuss specific patents surfaced by this triage outside privileged
channels.

---

## Matter context

**Matter context.** Check `## Matter workspaces` in the practice-level CLAUDE.md. If `Enabled` is `✗` (the default for in-house users), skip the rest of this paragraph — skills use practice-level context and the matter machinery is invisible. If enabled and there is no active matter, ask: "Which matter is this for? Run `/ip-legal:matter-workspace switch <slug>` or say `practice-level`." Load the active matter's `matter.md` for matter-specific context and overrides. Write outputs to the matter folder at `~/.claude/plugins/config/claude-for-legal/ip-legal/matters/<matter-slug>/`. Never read another matter's files unless `Cross-matter context` is `on`.
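
The branching above can be sketched as two small checks. This is a minimal
sketch, assuming the `Enabled` and `Cross-matter context` settings have already
been parsed into booleans; the function names and return values are
hypothetical, not part of the plugin.

```python
from typing import Optional


# Hypothetical helper: decides which context the triage runs in.
def resolve_context(enabled: bool, active_matter: Optional[str]) -> str:
    if not enabled:
        return "practice-level"  # matter machinery stays invisible
    if active_matter:
        return f"matter:{active_matter}"  # load this matter's matter.md
    return "ask"  # enabled but nothing active: ask which matter


# Hypothetical helper: guards reads of matter folders.
def may_read_matter(target: str, active: Optional[str], cross_matter_on: bool) -> bool:
    # The active matter is always readable; any other needs the opt-in.
    return target == active or cross_matter_on
```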

Patent FTO matters are particularly common candidates for **clean-team** or
**heightened** confidentiality at matter-open. Respect the matter's confidentiality
marking from `matter.md`.

---

## Load the practice profile first

Before running triage, read `~/.claude/plugins/config/claude-for-legal/ip-legal/CLAUDE.md`. Pull:

- **Role** from `## Who's using this` (lawyer vs. non-lawyer changes the
  work-product header and the non-lawyer gate below).
- **Registered in** and **enforce where** from `## IP practice profile` and
  `## Enforcement posture` (useful for defensive-portfolio cross-check and for
  jurisdiction defaults).
- **Patent OC** from `## IP practice profile` → `Outside counsel roster` for
  the routing step.
- **Integrations** from `## Available integrations` — specifically Solve
  Intelligence, or any patent-research MCP. Determines what searches
  are available.
- **Decision posture** from `## Decision posture on subjective legal calls` —
  this skill never concludes "does not infringe."

If `~/.claude/plugins/config/claude-for-legal/ip-legal/CLAUDE.md` contains `[PLACEHOLDER]` or `[Your Company Name]`, surface this bounce:

> I notice you haven't configured your practice profile yet — that's how I tailor posture, jurisdictions, and approval chain to your practice.
>
> **Two choices:**
> - Run `/ip-legal:cold-start-interview` (2 minutes) to configure your profile, then I'll run this tailored to YOUR practice.
> - Say **"provisional"** and I'll run this against generic defaults — US jurisdiction, middle risk appetite, lawyer role, no playbook — and tag every output `[PROVISIONAL — configure your profile for tailored output]` so you can see what I do before committing.

### Provisional mode

If the user says "provisional," run the FTO triage normally using these generic defaults: middle risk appetite, lawyer role, US jurisdiction, no playbook (do the full analysis rather than matching against a position list). Tag the reviewer note and every finding block with `[PROVISIONAL]`. At the end of the output, append:

> "That was a generic run against default assumptions. Run `/ip-legal:cold-start-interview` to get output calibrated to YOUR practice — your playbook, your jurisdiction, your risk appetite. 2 minutes."

---

## Intake

Ask in a single batch:

> I'll run an FTO triage. A few questions first:
>
> 1. **Product, process, or feature.** What's being made, used, offered for
>    sale, sold, or imported? Describe it plainly — the technical essence, not
>    the marketing pitch.
> 2. **Technical detail.** Any architectural diagrams, claim-relevant specs, a
>    public product page, or a spec document you can share? (The more detail,
>    the more real the triage.)
> 3. **Jurisdictions.** Where will it be made, used, sold, offered for sale,
>    imported? (Each is a separate infringing act under 35 U.S.C. § 271. I'll
>    default to the US if you don't specify.)
> 4. **Known patents.** Are there patents already on your radar — a competitor's
>    portfolio, a known SEP pool, an NPE letter, something an engineer
>    mentioned?
> 5. **Timing.** How close is this to launch? If it's months out, the triage
>    is early and design-around is on the table. If it's already shipping,
>    we're in cover-our-downside mode.

Wait for the answer. If the description is vague ("an AI agent," "a database"),
push once:

> Give me the technical essence — what does the thing do, how does it do it,
> and what's the piece you think might be novel? Patent claims live at that
> level.

---

## Scope — utility patents only

**This skill analyzes utility patents.** If a patent on the radar has a `D`,
`RE`, or `PP` prefix, flag it and route out, do not claim-chart it:

- **`D` (design patent).** Different test entirely — ordinary observer under
  *Egyptian Goddess, Inc. v. Swisa, Inc.*, 543 F.3d 665 (Fed. Cir. 2008) (en
  banc), overall ornamental appearance, no claim chart. Route to the
  `infringement-triage` design patent branch and to design patent counsel.
  **Design patents are not analyzed in this FTO triage** — a design-patent
  overlap must be flagged as a separate workstream.
- **`RE` (reissue).** Treat as a utility patent with added §252 intervening-
  rights and recapture-rule flags.
- **`PP` (plant patent).** Route to plant-patent counsel; out of scope.
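
The per-prefix handling in these bullets can be sketched as a lookup. A minimal
sketch, assuming US numbers written with an optional `US` country code, commas,
or spaces; the function name and route labels are hypothetical, and the pattern
does not tell issued patents from published applications.

```python
import re

# Hypothetical route labels, one per prefix; None means no prefix (utility).
ROUTES = {
    "D": "route out: design patent counsel",
    "PP": "route out: plant-patent counsel",
    "RE": "treat as utility, with intervening-rights and recapture flags",
    None: "chart",
}

# Optional country code, optional prefix, then digits; a trailing kind code is ignored.
US_NUMBER = re.compile(r"(?:US)?(RE|PP|D)?\d+")


# Hypothetical helper: maps a patent number to a route label.
def route_by_prefix(number: str) -> str:
    cleaned = re.sub(r"[\s,]", "", number.upper())
    match = US_NUMBER.match(cleaned)
    if match is None:
        return "manual review: not a recognized US number"
    return ROUTES[match.group(1)]
```

Anything the pattern does not recognize (a `DE` or `EP` number, for example)
goes to a person rather than defaulting to a chart.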

Also cross-flag **trade dress**: if the product's appearance is the risk,
the same facts may be a §43(a) product-configuration claim that requires
secondary meaning (*Wal-Mart Stores, Inc. v. Samara Bros., Inc.*, 529 U.S.
205 (2000)) and non-functionality (*TrafFix Devices, Inc. v. Marketing
Displays, Inc.*, 532 U.S. 23 (2001)). Flag as a parallel track.

---

## Search

### What the user has connected

Read `## Available integrations`:

- **Solve Intelligence connected:** run a preliminary search across the
  technical description. Note the date of the search, the query used, the
  jurisdictions covered, and any date window (current in-force patents; recent
  published applications).
- **Patent-research MCP available (Google Patents Public Datasets, PatSnap
  export):** use it.
- **None of the above:** explicitly say so. Do not infer patents from model
  knowledge and present them as search results.
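
One way to keep the search record honest is to make every logged field
mandatory and give "no search" its own explicit path. A minimal sketch; the
`SearchRun` class, its field names, and `scope_line` are hypothetical and do
not call any real connector.

```python
from dataclasses import dataclass
from datetime import date
from typing import Optional, Tuple


# Hypothetical record: no defaults, so a run cannot be logged with a field missing.
@dataclass(frozen=True)
class SearchRun:
    database: str
    run_on: date
    query: str
    jurisdictions: Tuple[str, ...]
    window: str


# Hypothetical helper: renders the scope line for the memo.
def scope_line(run: Optional[SearchRun]) -> str:
    if run is None:
        # No connector means no search; model recall is never logged as a run.
        return "No patent database search was run."
    return (
        f"{run.database}, searched {run.run_on.isoformat()}; "
        f"query: {run.query}; "
        f"jurisdictions: {', '.join(run.jurisdictions)}; "
        f"window: {run.window}"
    )
```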

### Fallback when no patent database is connected

Write this exact statement in the output:

> **No patent database search was run.** This triage did not hit Solve
> Intelligence Patents, USPTO Patents Full-Text, EPO Espacenet,
> Google Patents, PatSnap, or any other patent corpus. A structured search
> across the jurisdictions in scope is required before relying on this triage
> for any launch decision. The analysis below is limited to patents and
> applications the user has named or that come up in the conversation.

Then proceed. The claim-chart-first-pass work below is still valuable — just
label the scope honestly.

### Supplementary signals (not a substitute)

If available and the user allows, sweep for non-patent signals that flag a
patent concern:

- **Competitor patent filings** around the product area.
- **Known NPE targeting** of the technology class (e.g., network-coding NPEs
  filing in the Eastern District of Texas, the District of Delaware, or the
  Western District of Texas).
- **Standard-essential patent (SEP) declarations** (IEEE, ETSI, 3GPP) if the
  product touches a relevant standard.
- **Reported litigation** in the technology space (CourtListener / RECAP, Unified
  Patents, Lex Machina).

Each signal is a reason to look harder, not a patent hit. Mark them as signals
in the output, not as identified patents.

---

## For each relevant patent found or supplied

Capture:

- **Patent number** (with application number if different) and **jurisdiction**
- **Title**
- **Assignee and inventors**
- **Priority date and issue date**
- **Expiration date** (per USPTO PAIR / PatentCenter / foreign equivalent —
  check term adjustments, term extensions, and terminal disclaimers)
- **Maintenance fee status / in-force status** — if a US patent has failed a
  3.5/7.5/11.5-year maintenance fee, it's expired and not a bar
- **Claim count — independent and dependent**
- **Independent claims as issued** (and any relevant amended claims from
  post-grant proceedings)
- **Related proceedings** — IPRs, PGRs, reexaminations, litigation history,
  PTAB outcomes
- **File wrapper highlights** — prosecution disclaimers, amendments that
  narrowed the claims, statements about scope
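
The date fields above can be cross-checked against a nominal calculation. A
minimal sketch, assuming a US utility patent filed on or after June 8, 1995,
with a 20-year term counted from the earliest US non-provisional or
international filing date it claims (not a provisional or foreign priority
date). It ignores term extensions and weekend or holiday rollover, and all
function names are hypothetical. The official record controls.

```python
import calendar
from datetime import date, timedelta
from typing import List, Optional, Tuple


# Hypothetical helper: adds months, clamping to the last day of a short month.
def add_months(start: date, months: int) -> date:
    total = start.month - 1 + months
    year, month = start.year + total // 12, total % 12 + 1
    return date(year, month, min(start.day, calendar.monthrange(year, month)[1]))


# Assumption: 20 years from earliest effective filing, plus adjustment days,
# capped by a terminal disclaimer date when one is recorded.
def nominal_expiration(
    earliest_filing: date,
    adjustment_days: int = 0,
    disclaimer_date: Optional[date] = None,
) -> date:
    end = add_months(earliest_filing, 240) + timedelta(days=adjustment_days)
    return min(end, disclaimer_date) if disclaimer_date else end


# Returns (fee due date, end of six-month grace period) for 3.5/7.5/11.5 years.
def maintenance_dates(issued: date) -> List[Tuple[date, date]]:
    return [(add_months(issued, m), add_months(issued, m + 6)) for m in (42, 90, 138)]
```

A mismatch between this estimate and the search result is a reason to pull the
official record, not a reason to overwrite either date.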

**Do not supplement silently.** If a search surfaces a patent, attribute the
result. If the user mentioned a patent, say that. Never invent a patent
number, never "fill in" a claim element the file doesn't support, never
imagine an expiration date. If maintenance fee status isn't available, write
"maintenance fee status not verified from search result — confirm in PAIR
before relying on in-force status."
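
The same rule can be enforced in the shape of the record: attribution is
required, and an unknown value renders as unverified instead of a guess. A
minimal sketch; `PatentRecord` and its fields are hypothetical and cover only
a subset of the capture list.

```python
from dataclasses import dataclass
from datetime import date
from typing import Optional


# Hypothetical record: None means "not in the source", never "assume a value".
@dataclass
class PatentRecord:
    number: str
    source: str  # search result link or "user-supplied"
    expiration: Optional[date] = None
    in_force: Optional[bool] = None

    def __post_init__(self) -> None:
        # Refuse a patent with no attribution.
        if not self.source.strip():
            raise ValueError(f"{self.number}: source attribution is required")

    def expiration_cell(self) -> str:
        return self.expiration.isoformat() if self.expiration else "unverified"

    def in_force_cell(self) -> str:
        if self.in_force is None:
            return "unverified"
        return "yes" if self.in_force else "no"
```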

---

## Claim-chart first pass

This is the core of the triage. Pick the patents with the most plausible read
on the product — usually the 2–5 with the closest technical mapping — and walk
each independent claim element-by-element.

**For each selected patent, write out one claim chart per independent claim:**

| Claim element | Does the product practice this? | Basis |
|---|---|---|
| "A [preamble phrase]" | [yes / no / possibly / depends on construction] | [one sentence — what in the product maps; what doesn't; what's ambiguous] |
| "comprising [element 1]" | [yes / no / possibly] | [mapping or gap] |
| "wherein [element 2]" | [yes / no / possibly] | [mapping or gap] |
| [continue for every element] | | |

**Rules for the chart:**

- **Every element matters.** A claim is infringed only if the accused product
  practices every element of that claim (all-elements rule), and one infringed
  claim is enough to infringe the patent. If one element is not literally
  present, there is no literal infringement of that claim. Do not skip elements.
- **Doctrine of equivalents is a separate pass.** First chart literal
  infringement. Then, for any "no" elements, note whether a DOE read is
  plausible (insubstantial differences / function-way-result). Flag DOE
  analysis as requiring attorney judgment — prosecution history estoppel and
  claim vitiation are common bars and the triage does not adjudicate them.
- **Claim construction is the attorney's job.** Where a term could be
  construed narrowly or broadly and the answer changes the infringement read,
  flag the term and note both constructions. Do not pick one silently.
- **Indirect infringement (induced, contributory) and divided infringement**
  are flags only. Do not attempt a full analysis; note that these may apply and
  require patent counsel.
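
The first three rules reduce to one literal test plus two flag lists. A minimal
sketch, assuming a chart is a mapping from element text to one of the four
answers in the table; the `Read` enum, `first_pass`, and the result keys are
hypothetical.

```python
from enum import Enum
from typing import Dict


# The four answers allowed in the chart's middle column.
class Read(Enum):
    YES = "yes"
    NO = "no"
    POSSIBLY = "possibly"
    CONSTRUCTION = "depends on construction"


# Hypothetical helper: summarizes one independent claim's chart.
def first_pass(chart: Dict[str, Read]) -> dict:
    if not chart:
        # all() on an empty chart would wrongly report a full literal read.
        raise ValueError("chart has no elements")
    return {
        # All-elements rule: a single non-"yes" breaks the literal read.
        "every_element_maps": all(r is Read.YES for r in chart.values()),
        # "no" elements go to a separate DOE pass for attorney judgment.
        "doe_flags": [e for e, r in chart.items() if r is Read.NO],
        # Disputed terms are listed, never resolved here.
        "construction_flags": [e for e, r in chart.items() if r is Read.CONSTRUCTION],
    }
```

The result has no "does not infringe" field: a broken literal read only moves
elements onto a flag list.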

> **Patent systems differ by jurisdiction.** The US claim chart (all-elements rule, doctrine of equivalents, prosecution history estoppel, §284/§289 damages) does not transfer to other systems:
> - **Germany:** Utility models (Gebrauchsmuster), the Schneidmesser/Kunststoffrohrteil questions for DOE, bifurcated validity/infringement proceedings.
> - **China:** Utility models (shiyong xinxing), CNIPA examination, different claim construction.
> - **Japan:** Utility models, JPO examination, a narrower DOE.
> - **Europe (unified patent court):** UPC procedure as of 2023.
>
> When non-US jurisdictions are in scope: "This analysis uses the US claim-charting framework. A product manufactured in China and sold in the EU needs CNIPA and EP analysis, not a US claim chart. I can flag the issues a US analysis surfaces, but the infringement and validity calls require [jurisdiction]-specific review."

**Decision posture:** per the practice profile, this skill never concludes "no
infringement." Use one of these three conclusions:

- "Product practices every element of Claim X as written; attorney review
  required before proceeding."
- "One or more elements are not clearly present; attorney review required to
  assess literal infringement and doctrine of equivalents."
- "Claim construction is dispositive on element [Y]; attorney construction
  required before proceeding."

---

## Open questions

Every patent surfaced in the triage should produce a list of open questions
that a real FTO study would answer. Examples:

- Is the patent enforceable? Is the current owner identified in the recorded
  assignments, and are there standing issues or inventorship defects?
- What did the applicant say about term [X] in prosecution, and does that
  limit the claim?
- Has this claim been the subject of an IPR or reexamination — what did the
  PTAB say about scope or validity?
- Is a license already available (standards pool, patent marking that points to
  existing licensees, open patent non-assertion commitment)?
- What's the real-world enforcement history of this assignee?

List them plainly.

---

## Recommended next steps

Bucket by what the triage found:

- **If every element of an independent claim maps to the product (literal read):**
  *Stop and get patent counsel.* Options typically include formal FTO opinion,
  design-around, license, challenge validity (IPR/PGR), or (rarely) proceed at
  risk. The choice is a business decision informed by counsel.
- **If elements cut both ways or claim construction is dispositive:**
  Full FTO study by registered patent counsel. Do not launch on this triage.
- **If the patent appears expired, abandoned, or unenforceable:** Attorney
  confirms the in-force status — the triage does not.
- **If no patents were identified and no database search was run:** A formal
  search is the next step, not a launch decision.
- **Always:** flag a willfulness risk. If the triage surfaces a specific
  patent, the company now has knowledge of it. Proceeding without further
  analysis can support a willfulness finding. Counsel should document the
  path forward.
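
A minimal sketch of the bucketing, assuming the buckets can overlap (one patent
may read literally while another looks expired), so steps accumulate instead
of short-circuiting. The function, its flags, and the step labels are
hypothetical.

```python
from typing import List


# Hypothetical helper: each flag summarizes findings across all charted patents.
def next_steps(
    *,
    literal_read: bool,
    mixed_or_construction: bool,
    appears_not_in_force: bool,
    patents_found: bool,
    database_searched: bool,
) -> List[str]:
    steps = []
    if literal_read:
        steps.append("stop and get patent counsel")
    if mixed_or_construction:
        steps.append("full FTO study by registered patent counsel")
    if appears_not_in_force:
        steps.append("attorney confirms in-force status")
    if not patents_found and not database_searched:
        steps.append("formal search")
    # Unconditional: the willfulness flag appears on every run.
    steps.append("flag willfulness risk")
    return steps
```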

---

## Output format

Prepend the work-product header from `~/.claude/plugins/config/claude-for-legal/ip-legal/CLAUDE.md` `## Outputs`. Mark the document as privileged if the role is lawyer; see the non-lawyer gate below if not.

```markdown
[WORK-PRODUCT HEADER]

# FTO Triage — First Pass (NOT AN OPINION)

**This is not a freedom-to-operate opinion.** A formal FTO opinion requires a
comprehensive search, full claim construction, and element-by-element
infringement analysis by registered patent counsel. Patent infringement is
strict liability; willful infringement triples damages. A "no obvious blocking
patents" result means the triage didn't find one — it does not mean the product
is clear. A registered patent attorney or agent evaluates before anyone relies
on this for a product decision.

**Triage result:** [GREEN / YELLOW / RED — one sentence why]

## Subject

- **Product / process / feature:** [description, technical essence]
- **Technical detail relied on:** [what was reviewed — spec, diagram, public
  page, code, engineer's description]
- **Jurisdictions in scope:** [make / use / sell / offer / import — per § 271]
- **Timing:** [pre-launch / near-launch / shipping]

## Search scope

- **Databases searched:** [Solve Intelligence / Google Patents /
  Espacenet / PatSnap — or "no database search run"]
- **Query / approach:** [query text, technology classes, keywords, classifications]
- **Date / date window:** [search date; in-force patents + applications
  published since YYYY-MM-DD]
- **Jurisdictions covered by the search:** [list]
- **What wasn't searched:** [named-assignee sweeps, SEP declarations, NPE
  portfolios, design patents, foreign equivalents — as applicable]

*If no database search was run:* **No patent database search was run.** This
triage did not hit Solve Intelligence Patents, USPTO Patents Full-Text,
EPO Espacenet, Google Patents, PatSnap, or any other patent corpus. A
structured search across the jurisdictions in scope is required before
relying on this triage for any launch decision.

## Patents identified

| Patent | Jurisdiction | Assignee | Priority / Issue | Expiration | In-force? | Source |
|---|---|---|---|---|---|---|
| [number] | [US/EP/...] | [assignee] | [dates] | [date] | [yes/no/unverified] | [search result link or "user-supplied"] |

## Claim charts — first pass

### [Patent number] — independent Claim [N]

> "[Exact text of Claim N]"

| Element | Practiced by the product? | Basis |
|---|---|---|
| [element 1] | [yes/no/possibly] | [mapping or gap] |
| [element 2] | [yes/no/possibly] | [mapping or gap] |

**Literal read:** [every element maps / one or more elements do not clearly
map / claim construction is dispositive on element [Y]]

**Doctrine of equivalents (flag only):** [DOE read plausible on element [Y] —
attorney construction required / not plausible on the surfaced elements /
prosecution history suggests estoppel]

**Indirect / divided infringement (flag only):** [note if any read depends on
induced, contributory, or divided infringement theories — attorney analysis
required]

*(Repeat for each independent claim of each selected patent.)*

## Open questions

- [question 1]
- [question 2]

## Signals (not confirmed patents)

- [competitor filings / NPE activity / SEP declarations / litigation in the
  technology space — each a reason to search harder, not an identified patent]

## Recommended next steps

- [full FTO study by patent counsel — first-line recommendation unless the
  search found nothing and comprehensive search already ran]
- [design-around options if a literal read was found]
- [license / IPR / PGR / at-risk analysis as counsel directs]
- [routing per `~/.claude/plugins/config/claude-for-legal/ip-legal/CLAUDE.md` —
  patent OC named in the practice profile]

## Willfulness note

This triage surfaces specific patents. Proceeding with the product without
further counsel review after this knowledge can support a willfulness finding
and enhanced damages under § 284. The path forward should be documented by
patent counsel; the business decision to launch, design around, or license is
informed by a formal FTO opinion and counsel's judgment, not by this triage.

## Citation verification

Every patent number, claim quote, date, and prosecution fact in this memo must
be verified against the authoritative source (USPTO PatentCenter / PAIR, EPO
register, national equivalent) before relying on it. Claim quotes are the
most common error site — a single word changes the analysis. Do not cite a
result you cannot open.
```

---

## Non-lawyer gate

Before issuing the output, read `## Who's using this`. If the Role is Non-lawyer:

> This output is a research triage, not legal advice. Launching, continuing to
> sell, or investing in this product based on this triage alone has legal
> consequences — including strict liability for patent infringement, with
> enhanced damages for willfulness. Patent counsel needs to evaluate before
> you move.
>
> Here's a brief to bring to an attorney — it'll cut the time the conversation
> takes:
>
> [Generate a 1-page summary: the product description, the jurisdictions in
> scope, the search run (and what wasn't searched), the patents surfaced and
> the claim-chart-first-pass reads, the open questions, and the three
> questions to ask the attorney.]
>
> If you need to find a licensed attorney, solicitor, barrister, or other
> authorised legal professional in your jurisdiction: for US patent work, a
> registered patent attorney or patent agent is required (not every lawyer is
> registered; the USPTO Office of Enrollment and Discipline maintains a
> directory). For other jurisdictions, use the relevant patent office register
> (EPO, UK IPO, etc.). Your professional regulator's referral service is a
> starting point (state bar in the US, SRA/Bar Standards Board in England &
> Wales, Law Society in Scotland/NI/Ireland/Canada/Australia, or your
> jurisdiction's equivalent); specifically ask for registered patent counsel.

Deliver the full triage memo alongside the brief. Do not withhold the analysis.
Flag that the triage itself is a privileged research document and should not
be forwarded to non-attorney third parties.

---

## Output location

If matter workspaces are enabled and a matter is active, write the output to
`~/.claude/plugins/config/claude-for-legal/ip-legal/matters/<matter-slug>/outputs/fto-triage-<subject-slug>-YYYY-MM-DD.md`.
Otherwise write to
`~/.claude/plugins/config/claude-for-legal/ip-legal/outputs/fto-triage-<subject-slug>-YYYY-MM-DD.md`
and surface the path.

Append a one-line entry to the matter's `history.md` if a matter is active.
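
The two paths differ only in the matter segment. A minimal sketch: the root and
filename pattern come from this section, while the function names and the slug
rule (lowercase, runs of other characters collapsed to `-`) are assumptions.

```python
import re
from datetime import date
from pathlib import PurePosixPath
from typing import Optional

ROOT = PurePosixPath("~/.claude/plugins/config/claude-for-legal/ip-legal")


# Assumed slug rule: lowercase letters and digits joined by single hyphens.
def slugify(subject: str) -> str:
    return re.sub(r"[^a-z0-9]+", "-", subject.lower()).strip("-")


# Hypothetical helper: builds the memo path without touching the filesystem.
def output_path(
    subject: str, on: date, workspaces_enabled: bool, matter: Optional[str]
) -> PurePosixPath:
    name = f"fto-triage-{slugify(subject)}-{on.isoformat()}.md"
    if workspaces_enabled and matter:
        return ROOT / "matters" / matter / "outputs" / name
    return ROOT / "outputs" / name
```

The `~` stays unexpanded here; wrap the result in `pathlib.Path(...)` and call
`.expanduser()` before writing.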

---

## Close with the next-steps decision tree

End with the next-steps decision tree per CLAUDE.md `## Outputs`. Customize the options to what this skill just produced — the five default branches (draft the X, escalate, get more facts, watch and wait, something else) are a starting point, not a lock-in. The tree is the output; the lawyer picks.

## What this skill does not do

- **Issue an FTO opinion.** Ever. The loudest guardrail in the plugin.
- **Construe claims.** Where construction is dispositive, it flags the term and
  both plausible constructions. It does not pick one.
- **Adjudicate validity.** It may note known PTAB proceedings; it does not
  opine on novelty, obviousness, § 101 eligibility, or § 112 (including
  enablement).
- **Draft patent claims.** This plugin does not go there; route to prosecution
  counsel.
- **Assess damages exposure.** Damages modeling is an expert's job.
- **Handle trade-secret or trademark analysis** — use `/ip-legal:infringement-triage`
  with the right mode.
- **Quote outputs to counterparties or non-privileged audiences.** This is a
  privileged research document.

---

## Tone

Technically precise. Element-by-element. Every flag is specific to a claim
element or a known patent. No hedging prose in the body — the guardrails at
the top and bottom do the scope work, and the analysis does the analysis. The
reader should leave knowing what the triage looked at, what it didn't, and
what the next step is.
