---
name: infringement-triage
description: >
  Infringement triage across trademark, copyright, patent, and trade secret —
  a flag list with the factors cutting each way, not a finding. Use when
  assessing whether someone is infringing your IP or whether you might be
  infringing theirs, when a knockoff or copycat surfaces, or when deciding
  whether a matter is worth pursuing and how.
argument-hint: "[describe the facts and which right — or just the facts and I'll ask which right]"
---

# /infringement-triage

**This is a triage, not a finding of infringement or non-infringement.**
Infringement analysis is fact-intensive and legally complex. Acting on a
triage — sending a cease-and-desist, refusing to stop, filing suit, or
deciding not to — without attorney review is how companies end up on the
wrong side of fee awards, Rule 11 sanctions, declaratory-judgment actions,
and (for patents) treble damages.

## Instructions

1. Read `~/.claude/plugins/config/claude-for-legal/ip-legal/CLAUDE.md`. If it
   contains `[PLACEHOLDER]`, stop and offer the two choices under "Load the
   practice profile first": run `/ip-legal:cold-start-interview`, or proceed in
   provisional mode.
2. Follow the workflow below.
3. Ask which right is at issue — trademark / copyright / patent / trade secret
   / mixed. If mixed, run each separately; do not blend.
4. Run common intake (party posture — senior or accused, jurisdiction, timing,
   exhibits).
5. Walk the mode-specific factors:
   - **Trademark** — circuit's confusion test + dilution (if famous) +
     false advertising (if a comparative claim).
   - **Copyright** — ownership + registration + access + substantial
     similarity + fair use + DMCA safe harbor (if applicable).
   - **Patent** — claim-chart first pass (route to `fto-triage` output
     structure); literal + DOE; indirect + divided; invalidity defenses to
     consider.
   - **Trade secret** — secrecy + reasonable measures + misappropriation;
     preemption + reverse-engineering flags.
6. Produce a flag list with direction — what cuts toward the senior party,
   what cuts toward the accused, what's mixed. Never conclude.
7. Write the triage memo to the matter folder or practice outputs folder. Apply
   the work-product header per role.
8. End with recommended next steps, the non-lawyer gate if the role is
   non-lawyer, and — if the practice posture supports assertion — an offer to
   draft the C&D via `/ip-legal:cease-desist` or the takedown via
   `/ip-legal:takedown`. Do not draft automatically.

This skill never concludes. If uncertain, flag — the attorney decides.

## Examples

```
/ip-legal:infringement-triage "competitor launched a tool called APEXSEED in class 9 — we have APEXLEAF registered in class 9; likely confusion?"
```

```
/ip-legal:infringement-triage "former engineer took notes on our model architecture to a competitor — possible trade secret?"
```

```
/ip-legal:infringement-triage
```

(With no argument, the skill asks which right is at issue and for the facts.)

---

## THIS IS A TRIAGE, NOT A FINDING

**The loudest guardrail in the plugin. Say this at the top of every output. Do
not drop it. Do not soften it.**

> **This is a triage, not a finding of infringement or non-infringement.**
> Infringement analysis is fact-intensive and legally complex. The triage
> identifies the factors and flags the ones that matter most; it does not
> conclude. A conclusion that something does or does not infringe is a legal
> opinion that requires an attorney's judgment on the facts, the claim or
> right scope, the relevant jurisdiction's law, and the likely defenses.
> Acting on a triage — sending a cease-and-desist, refusing to stop, filing
> suit, or deciding not to — without attorney review is how companies end up
> on the wrong side of fee awards, Rule 11 sanctions, declaratory-judgment
> actions, and (for patents) treble damages.

Under-calling a conflict is a one-way door: a C&D goes unsent and the mark goes
generic in the market; a claim goes unpursued and the statute of limitations
runs; a copied copyrighted work stays on the site. Over-calling is a two-way
door: the attorney narrows it. Stay on the two-way-door side.

---

## Matter context

**Matter context.** Check `## Matter workspaces` in the practice-level CLAUDE.md. If `Enabled` is `✗` (the default for in-house users), skip the rest of this paragraph — skills use practice-level context and the matter machinery is invisible. If enabled and there is no active matter, ask: "Which matter is this for? Run `/ip-legal:matter-workspace switch <slug>` or say `practice-level`." Load the active matter's `matter.md` for matter-specific context and overrides. Write outputs to the matter folder at `~/.claude/plugins/config/claude-for-legal/ip-legal/matters/<matter-slug>/`. Never read another matter's files unless `Cross-matter context` is `on`.

Infringement triages often lead into cease-and-desist drafting or takedown
routing. In private practice, open a matter if one isn't active: the triage,
the C&D, and any downstream response belong in one workspace.
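
The matter-context rules reduce to a small decision table. This is a minimal
sketch, not how the plugin is implemented; the function names, parameters, and
return labels (`practice`, `ask`, `matter`) are hypothetical, while the paths
come from this section.

```python
from pathlib import PurePosixPath

BASE = PurePosixPath("~/.claude/plugins/config/claude-for-legal/ip-legal")


# Hypothetical helper: decides which context the triage loads.
def resolve_context(enabled, active_slug, said_practice_level=False):
    if not enabled or said_practice_level:
        return ("practice", None)  # use practice-level context only
    if active_slug is None:
        return ("ask", None)  # ask "Which matter is this for?"
    return ("matter", BASE / "matters" / active_slug / "matter.md")


# Hypothetical helper: another matter's files stay closed unless
# Cross-matter context is on.
def may_read(requested_slug, active_slug, cross_matter_on):
    return requested_slug == active_slug or cross_matter_on
```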

---

## Load the practice profile first

Read `~/.claude/plugins/config/claude-for-legal/ip-legal/CLAUDE.md`. Pull:

- **Role** from `## Who's using this`.
- **Enforcement posture** from `## Enforcement posture` — the triage output
  should end with a routing suggestion consistent with the stated posture
  (aggressive / measured / conservative) and the named approver for the
  relevant letter type.
- **Registered in / enforce where** from `## IP practice profile` — determines
  which circuit / jurisdiction test to apply by default.
- **Integrations** from `## Available integrations`: CourtListener and
  Solve Intelligence each affect whether the triage can cite case law,
  prior rulings, or prior art.
- **Decision posture** from `## Decision posture on subjective legal calls` —
  this skill never concludes on a subjective threshold.

If the config has `[PLACEHOLDER]`, surface this bounce:

> I notice you haven't configured your practice profile yet — that's how I tailor posture, jurisdictions, and approval chain to your practice.
>
> **Two choices:**
> - Run `/ip-legal:cold-start-interview` (2 minutes) to configure your profile, then I'll run this tailored to YOUR practice.
> - Say **"provisional"** and I'll run this against generic defaults — US jurisdiction, middle risk appetite, lawyer role, no playbook — and tag every output `[PROVISIONAL — configure your profile for tailored output]` so you can see what I do before committing.

### Provisional mode

If the user says "provisional," run the infringement triage normally using these generic defaults: middle risk appetite, lawyer role, US jurisdiction, no playbook (do the full analysis rather than matching against a position list). Tag the reviewer note and every finding block with `[PROVISIONAL]`. At the end of the output, append:

> "That was a generic run against default assumptions. Run `/ip-legal:cold-start-interview` to get output calibrated to YOUR practice — your playbook, your jurisdiction, your risk appetite. 2 minutes."
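
The profile load and the placeholder gate can be sketched together. The heading
names and provisional defaults come from this section; splitting the file on
`## ` lines, the function names, the dictionary keys, and the state labels are
assumptions for illustration.

```python
import re

WANTED = [
    "Who's using this",
    "Enforcement posture",
    "IP practice profile",
    "Available integrations",
    "Decision posture on subjective legal calls",
]
# Key names are hypothetical; the values are the provisional defaults.
DEFAULTS = {"risk": "middle", "role": "lawyer", "jurisdiction": "US", "playbook": None}


def read_sections(text):
    """Map each `## ` heading to its body (assumes plain ATX headings)."""
    parts = re.split(r"^## (.+)$", text, flags=re.MULTILINE)
    # parts = [preamble, heading1, body1, heading2, body2, ...]
    return {h.strip(): b.strip() for h, b in zip(parts[1::2], parts[2::2])}


def load_profile(text, said_provisional):
    """Hypothetical gate: returns a state label and the context to use."""
    if "[PLACEHOLDER]" not in text:
        sections = read_sections(text)
        # A missing heading comes back as None so it can be surfaced.
        return "configured", {h: sections.get(h) for h in WANTED}
    if said_provisional:
        return "provisional", dict(DEFAULTS)
    return "bounce", None  # show the two choices and wait
```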

---

## Mode selection

Once the practice profile is loaded, ask this before anything else:

> Which right are we triaging?
>
> 1. **Trademark** — confusion, dilution, or false advertising
> 2. **Copyright** — substantial similarity, fair use, DMCA safe harbor
> 3. **Patent** — claim-chart first pass, literal read + doctrine of equivalents
> 4. **Trade secret** — secrecy, reasonable measures, misappropriation
> 5. **Mixed / not sure** — describe the facts and I'll pick

If the user picks "not sure," help them sort. The same facts can implicate
multiple rights. For example, a competitor's product uses our logo (trademark),
is a near-copy of ours (possible patent, copyright on packaging, possible trade
dress), and was launched by a former employee (trade secret).

**If more than one right is in play, run the triage for each, separately.**
Don't mash them together. Each right has different factors, different
jurisdictional rules, and different remedies.
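
One way to keep the runs separate is to give each right its own factor list and
never merge them. A minimal sketch: the factor groups are the ones this skill
walks, and `FACTOR_GROUPS` and `plan_triages` are hypothetical names.

```python
# Hypothetical lookup: factor groups per mode, as listed in this skill.
FACTOR_GROUPS = {
    "trademark": ["confusion", "dilution", "false advertising"],
    "copyright": ["ownership", "registration", "access + substantial similarity",
                  "fair use", "DMCA safe harbor"],
    "patent": ["claim chart", "literal + DOE", "indirect + divided", "defenses"],
    "trade secret": ["secrecy", "reasonable measures", "misappropriation",
                     "preemption"],
}


def plan_triages(rights):
    """Return one independent work plan per right; nothing is blended."""
    unknown = [r for r in rights if r not in FACTOR_GROUPS]
    if unknown:
        raise ValueError(f"sort these with the user first: {unknown}")
    # Copy each list so edits to one plan do not alter the shared lookup.
    return {right: list(FACTOR_GROUPS[right]) for right in rights}
```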

---

## Intake (common to all modes)

> Before I walk factors:
>
> 1. **Posture.** Are you the potentially senior party (they're taking
>    yours) or the potentially accused party (we're the ones being looked at)?
>    The factors are symmetric but the output differs — a "mine's being
>    copied" triage routes toward an assertion letter; a "we might be
>    exposed" triage routes toward a risk memo.
> 2. **Jurisdiction.** Which country / circuit / court? US federal default if
>    not specified. Flag if foreign law may apply.
> 3. **Timing.** Is a statute of limitations or laches clock running?
> 4. **What exhibits / evidence / source documents do you have?** A screenshot,
>    a URL, a packaging photo, a code excerpt, an ex-employee contract.

Wait for the answer before walking factors.

---

## Trademark mode

### Confusion

Use the applicable circuit's multi-factor test. Cite the test (du Pont /
Polaroid / Sleekcraft / other — see the `clearance` skill for the case
citations and pick logic). Walk each factor and flag what cuts each way.

- **Similarity of marks** — sight / sound / meaning / commercial impression.
- **Similarity of goods or services** — expected-source test, not identity.
- **Channels of trade.**
- **Consumer sophistication.**
- **Strength of the senior mark** — fanciful / arbitrary / suggestive /
  descriptive with secondary meaning / generic.
- **Intent** — evidence of copying, knock-off trade dress, near-miss mark.
- **Actual confusion** — any evidence (surveys, misdirected inquiries, social).
- **Likelihood of expansion / bridge-the-gap** — whether the zones overlap
  commercially.

### Dilution

Apply the federal TDRA (15 U.S.C. § 1125(c)) and any applicable state statute.

- **Fame threshold.** The senior mark must be famous to the general consuming
  public — a niche-famous mark is not enough. *Starbucks Corp. v. Wolfe's
  Borough Coffee, Inc.*, 588 F.3d 97 (2d Cir. 2009) is representative.
- **Blurring vs. tarnishment.** Blurring = distinctiveness harm; tarnishment
  = reputation harm.
- **Defenses** — comparative advertising, news reporting, fair use,
  non-commercial use.

If the senior mark is not plainly famous nationally, flag dilution as a
stretch.

### False advertising / comparative claims

If the triage is prompted by a competitor's comparative ad or a claim about
product attributes:

- Apply Lanham Act § 43(a) / 15 U.S.C. § 1125(a) for the materiality,
  falsity-or-misleading, deception, commercial-speech, and injury elements.
- Flag whether the statement is literally false, implicitly false, or
  puffery. Puffery is not actionable.
- Substantiation evidence the claimant has or needs.

### Output

Factors table; what cuts each way; a "not a finding" conclusion line. End with
a routing suggestion against the enforcement posture in the practice profile.

---

## Copyright mode

### Ownership

Is the claimant the owner (or an exclusive licensee with standing)? Flag
work-for-hire issues, joint authorship, assignments, and termination rights.

### Registration

17 U.S.C. § 411 requires registration (or preregistration) as a precondition
to filing an infringement action in US federal court. *Fourth Estate Public
Benefit Corp. v. Wall-Street.com, LLC*, 586 U.S. 296 (2019) — registration
means actually issued, not just applied for. Flag registration status; if
not registered, flag the practical bar on filing.

### Access + substantial similarity

Two paths to proving copying:

- **Access + probative similarity** — defendant had access and the works share
  features probative of copying.
- **Striking similarity** — even absent proof of access, the similarity is so
  striking that independent creation is unlikely.

For substantial similarity, apply the circuit's test (Second Circuit's
ordinary-observer; Ninth Circuit's extrinsic / intrinsic under *Krofft* and
*Swirsky*; Fourth / Seventh / Eleventh circuits' variations). Flag which
test applies.

### Fair use

17 U.S.C. § 107 four factors, analyzed as a whole:

1. Purpose and character of the use (transformativeness; commercial vs.
   non-commercial).
2. Nature of the copyrighted work (factual / functional vs. creative).
3. Amount and substantiality of the portion used.
4. Effect on the market for the original.

Recent touchstones: *Google LLC v. Oracle America, Inc.*, 593 U.S. 1 (2021);
*Andy Warhol Found. for the Visual Arts, Inc. v. Goldsmith*, 598 U.S. 508
(2023). Flag the transformativeness analysis carefully — *Warhol* narrowed
the scope of transformative use and is still being applied by lower courts.

### DMCA safe harbor

17 U.S.C. § 512. If the accused is a service provider hosting user content,
flag whether § 512(c) applies: designated agent, notice-and-takedown
procedure, no actual or red-flag knowledge, no financial benefit
attributable to infringement the provider could control, expeditious
takedown on valid notice. Repeat-infringer policy required. Safe harbor does
not cover direct infringement by the service provider itself.
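
The safe-harbor conditions work as a three-state checklist: shown, not shown,
or not yet known. A minimal sketch that flags direction without deciding
whether the harbor applies; the condition labels are shorthand, and the
function name and `open` label are assumptions.

```python
# Shorthand labels for the conditions in this section (not statutory text).
CONDITIONS = [
    "designated agent",
    "notice-and-takedown procedure",
    "no actual or red-flag knowledge",
    "no financial benefit from controllable infringement",
    "expeditious takedown on valid notice",
    "repeat-infringer policy",
]

# True cuts toward the accused provider, False toward the rights holder,
# and None (no facts yet) stays open instead of defaulting to either side.
DIRECTION = {True: "accused", False: "senior", None: "open"}


def safe_harbor_flags(facts):
    """Hypothetical helper: one (condition, direction) pair per condition."""
    return [(c, DIRECTION[facts.get(c)]) for c in CONDITIONS]
```

The function deliberately returns no overall yes or no. Whether a condition
such as red-flag knowledge is met is the attorney's call.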

### Output

Factors flagged; fair-use balance with "the triage does not conclude";
ownership / registration / safe-harbor threshold notes. Routing per posture.

---

## Patent mode

**Route to `/ip-legal:fto-triage` for the detailed framework.** This mode is the
mirror image of the FTO skill — same claim charts, same doctrine-of-equivalents
flag, same all-elements rule — applied to an accused product instead of one's
own.

### Design patent (D-number) — branch before the workflow

**Check the asserted patent's registration number FIRST.** If it has a `D`,
`RE`, or `PP` prefix (e.g., `D712,345`), it's not a utility patent and the
workflow below does NOT apply. Branch per prefix:

- **`D` prefix — design patent (35 U.S.C. §171).** Different test, different
  claim structure, different damages. Do NOT build a claim chart, do NOT run
  doctrine of equivalents, do NOT do element-by-element mapping. Design
  patents have a single claim defined by the drawings; charting a figure as
  if it were a utility claim element list is wrong doctrine.
- **`RE` prefix — reissue patent.** Treat as the utility patent it reissued,
  but flag reissue-specific defenses (intervening rights under §252,
  recapture rule, original-patent requirement).
- **`PP` prefix — plant patent.** Separate regime (35 U.S.C. §161). Asexually
  reproduced plant varieties. Route to plant-patent counsel; this skill does
  not analyze plant patents.
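
The prefix branch can be sketched as a lookup. This assumes US issued-patent
numbers (optionally written with a leading `US`, commas, or a trailing kind
code) and, like the `RE` branch, a reissue of a utility patent. The function
name and route labels are hypothetical.

```python
import re

# Hypothetical route labels; the flags come from the branches in this section.
ROUTES = {
    "D": ("design triage", ["no claim chart", "no DOE", "§289 damages flag"]),
    # Assumption: the reissued original was a utility patent.
    "RE": ("utility workflow", ["intervening rights (§252)", "recapture rule",
                                "original-patent requirement"]),
    "PP": ("plant-patent counsel", ["not analyzed by this skill"]),
    None: ("utility workflow", []),  # no prefix
}


def route_patent(number):
    """Return (route, flags) for a US patent number such as 'D712,345'."""
    cleaned = re.sub(r"[\s,]", "", number.upper())
    match = re.match(r"(?:US)?(D|RE|PP)?\d", cleaned)
    if match is None:
        raise ValueError(f"unrecognized number, ask the user: {number!r}")
    return ROUTES[match.group(1)]


print(route_patent("D712,345")[0])  # design triage
```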

**Design patent infringement test — ordinary observer.** *Egyptian Goddess,
Inc. v. Swisa, Inc.*, 543 F.3d 665 (Fed. Cir. 2008) (en banc). The question
is whether an ordinary observer, **familiar with the prior art designs**,
would be deceived into thinking the accused design is the same as the
patented design. Compare **overall ornamental appearance**, not individual
elements. The accused product must appropriate the **novelty** that
distinguishes the patented design from the prior art (the "point of novelty"
survives as a guidepost inside the ordinary-observer test, not as a separate
test).

**Functional-vs-ornamental filter.** Design patents protect ornamental
features only; functional features are not protected. If the accused
similarity is in features dictated by function, flag that the overlap may
fall outside the patented scope.

**§289 total-profit damages flag.** Design patent damages under 35 U.S.C.
§289 are the infringer's **total profits on the "article of manufacture,"**
which can be the whole product or a component. *Samsung Electronics Co. v.
Apple Inc.*, 580 U.S. 53 (2016). This is a separate analysis from utility
patent reasonable-royalty / lost-profits and is specialist work — do not
compute.

**Trade dress cross-flag.** The same ornamental-shape facts are usually also
a **trade dress** question under Lanham Act §43(a) (15 U.S.C. §1125(a)).
Product configuration trade dress requires **secondary meaning** (*Wal-Mart
Stores, Inc. v. Samara Bros., Inc.*, 529 U.S. 205 (2000)) and must be
**non-functional** (*TrafFix Devices, Inc. v. Marketing Displays, Inc.*,
532 U.S. 23 (2001)). Flag trade dress as a parallel track; the tests are
different but the evidence overlaps.

### Design patent triage — output

Because you cannot see the patent drawings or the accused product directly,
the design patent triage is mostly a request for the materials and a frame
for the analysis:

- **Ask for the drawings.** "I can't run the ordinary-observer test without
  seeing the patent figures and the accused product. Paste or attach: (a)
  the patent drawings (all figures, including any broken-line disclaimers),
  (b) photos of the accused product from comparable angles, (c) any prior
  art designs you're aware of."
- **Prior-art landscape.** Ordinary observer is a *comparison* test — the
  observer is "familiar with the prior art," so the scope of the patented
  design narrows as the prior-art field crowds. Flag what prior art is
  known and what's missing.
- **Functional-vs-ornamental analysis.** Walk the features and flag which
  look functional (and therefore unprotected) vs. ornamental.
- **Broken lines.** Design patents use solid lines for claimed features and
  broken lines for unclaimed environmental context. Flag whether the
  alleged copying is in claimed (solid-line) or unclaimed (broken-line)
  territory.
- **§289 damages flag** as above.
- **Trade dress cross-flag** as above.

**Route to a design patent specialist for anything beyond first-pass triage.**
Design patent litigation is a subspecialty (Perkins Coie, Sterne Kessler,
Desmarais, Kirkland's design team, Gibson Dunn's design group are
representative; use your practice profile's IP litigation OC as the starting
point). This skill flags issues; it does not assess infringement.

### Utility patent workflow

The rest of this mode assumes the asserted patent is a **utility patent**
(no `D`/`RE`/`PP` prefix). If the D-number branch above applies, stop here.

> **Patent systems differ by jurisdiction.** The US claim chart (all-elements rule, doctrine of equivalents, prosecution history estoppel, §284/§289 damages) does not transfer to other systems:
> - **Germany:** Utility models (Gebrauchsmuster), the Schneidmesser/Kunststoffrohrteil questions for DOE, bifurcated validity/infringement proceedings.
> - **China:** Utility models (shiyong xinxing), CNIPA examination, different claim construction.
> - **Japan:** Utility models, JPO examination, a narrower DOE.
> - **Europe (Unified Patent Court):** UPC procedure, in operation since 2023.
>
> When non-US jurisdictions are in scope: "This analysis uses the US claim-charting framework. A product manufactured in China and sold in the EU needs CNIPA and EP analysis, not a US claim chart. I can flag the issues a US analysis surfaces, but the infringement and validity calls require [jurisdiction]-specific review."

### Workflow

- Accused product / process / method — described in technical detail.
- Identified patent(s) at issue.
- Claim chart for each independent claim: element-by-element mapping to the
  accused product.
- Literal infringement first. DOE as a flag.
- Indirect (induced, contributory) and divided infringement as flags.
- **Invalidity defenses to consider** — anticipation (§ 102), obviousness
  (§ 103), § 112 written-description / enablement / definiteness, § 101
  subject-matter eligibility (*Alice* / *Mayo*). Known IPR or PGR outcomes,
  known prior art, known prosecution history. Flag each; do not opine.
- **Unenforceability defenses** — inequitable conduct flag, prosecution
  laches flag, assignor / licensee estoppel flag. Each is attorney-only.
- **Damages posture** — lost profits vs. reasonable royalty (Georgia-Pacific
  factors), marking, pre-suit notice, willfulness (reading this triage may
  factor into willfulness — see the FTO skill's willfulness note).
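
Under the all-elements rule, every element of a claim has to be found in the
accused product, literally or by equivalent. A minimal sketch of how a
first-pass chart for one independent claim might surface flags without
concluding; the read labels, function name, and sample elements are
hypothetical.

```python
READS = ("literal", "doe", "missing", "unknown")  # hypothetical labels


def first_pass_flags(chart):
    """chart: list of (claim element, read) pairs for one independent claim."""
    groups = {read: [] for read in READS}
    for element, read in chart:
        groups[read].append(element)

    flags = []
    if groups["missing"]:
        # One unmatched element is enough to raise the all-elements flag.
        flags.append("all-elements gap: " + ", ".join(groups["missing"]))
    if groups["doe"]:
        flags.append("DOE flag: " + ", ".join(groups["doe"]))
    if groups["unknown"]:
        flags.append("needs facts: " + ", ".join(groups["unknown"]))
    return flags


# Hypothetical claim elements, for illustration only.
chart = [("housing", "literal"), ("spring latch", "doe"), ("sensor", "unknown")]
print(first_pass_flags(chart))  # ['DOE flag: spring latch', 'needs facts: sensor']
```

An empty flag list means every element has a literal first-pass read. It is
still not a finding: claim construction and the defenses remain open.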

### Output

Claim charts. Element flags. Defense flags. Routing to patent counsel. See
the `fto-triage` skill for the full output structure — the infringement-triage
patent mode uses the same format with "accused product" substituted for
"own product."

### Handoff to the full claim chart

For a detailed element-by-element claim chart suitable for infringement or
invalidity contentions, run `/litigation-legal:claim-chart`. This triage's
claim chart is a first pass to identify the strongest and weakest mappings;
the litigation claim chart builds the full chart with pin cites, claim
construction flags, dependent claims, and the verification workflow that
contentions require.

---

## Trade secret mode

### Was it a secret?

Apply the Defend Trade Secrets Act (18 U.S.C. § 1836 et seq.) for federal
purposes and the applicable state UTSA (or, in New York / Massachusetts /
other non-UTSA jurisdictions, the state's common-law test). Flag:

- **Not generally known** — to the public or to others in the industry who can
  obtain economic value from disclosure.
- **Economic value from secrecy** — independent economic value actual or
  potential, derived from not being generally known.
- **Combinations and compilations** — a combination of public elements can
  be a trade secret (*Altavion v. Konica Minolta*, and the Restatement view).

### Reasonable measures

- NDAs with employees, contractors, counterparties. Scope, signed, enforced?
- Access controls — technical (role-based), physical (doors, badges),
  organizational (need-to-know).
- Marking — confidentiality legends on documents, code, data.
- Exit interviews / return of materials on termination.
- Trade-secret policy / training.

Flag what's in place and what's missing. *Reasonable* is fact-specific; the
triage does not decide whether the measures were reasonable — it lists them.
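
Listing the measures without scoring them can be sketched as a sort into three
buckets. The measure labels condense the list in this section; the function
name and bucket names are assumptions.

```python
# Condensed labels for the measures in this section.
MEASURES = [
    "NDAs",
    "technical access controls",
    "physical access controls",
    "need-to-know limits",
    "confidentiality marking",
    "exit interviews / return of materials",
    "policy / training",
]


def inventory(evidence):
    """Hypothetical helper: evidence maps a measure to True or False."""
    buckets = {"in place": [], "missing": [], "unknown": []}
    label = {True: "in place", False: "missing", None: "unknown"}
    for measure in MEASURES:
        # No count or score is computed; "reasonable" is not decided here.
        buckets[label[evidence.get(measure)]].append(measure)
    return buckets
```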

### Misappropriation

Acquisition by improper means, or disclosure / use in breach of duty.
Improper means includes theft, bribery, misrepresentation, breach or
inducement of breach of a duty to maintain secrecy, or espionage (electronic
or otherwise). 18 U.S.C. § 1839(6).

- **Former employee fact pattern:** new employer, overlapping work,
  departure timing, documents taken (and returned?), access logs, recruiting
  channels, assignment and invention-assignment agreements.
- **Inadvertent disclosure:** Was disclosure made by a person with a duty? Did
  the recipient know or have reason to know of the breach?
- **Reverse engineering:** excluded from "improper means" (§ 1839(6)(B)), so it
  is a defense if the means were lawful. Flag whether reverse engineering is
  plausible on the facts.

### Preemption

Where state tort claims (unfair competition, conversion, breach of confidence)
might be preempted by the UTSA, flag preemption. Some jurisdictions preserve
contract claims; others preempt most tort claims addressing the same facts.

### Output

Three flag groups — secrecy, measures, misappropriation — each with what cuts
each way. Routing per posture.

---

## Output format (all modes)

Prepend the work-product header from `~/.claude/plugins/config/claude-for-legal/ip-legal/CLAUDE.md` `## Outputs`.

```markdown
[WORK-PRODUCT HEADER]

# Infringement Triage — [Trademark | Copyright | Patent | Trade Secret] (NOT A FINDING)

**This is a triage, not a finding of infringement or non-infringement.** The
triage identifies factors and flags what matters most; it does not conclude.
A conclusion requires an attorney's judgment on the facts, the right scope,
jurisdiction, and defenses. Acting on a triage without attorney review is
how companies end up on the wrong side of fee awards, Rule 11 sanctions,
declaratory-judgment actions, and enhanced damages.

**Triage result:** [GREEN / YELLOW / RED — one sentence why]

## Posture and scope

- **Party posture:** [senior / accused]
- **Right at issue:** [trademark / copyright / patent / trade secret]
- **Jurisdiction:** [US federal — specific circuit / state / foreign]
- **Legal framework applied:** [cite the governing test and statute]
- **Statute of limitations / laches posture:** [clock status]
- **Exhibits / evidence reviewed:** [list]

## Factor analysis

[Mode-specific factor table — confusion factors / fair-use factors / claim chart
/ trade-secret elements. Each factor has a flag and a direction. This is
a flag list, not a verdict.]

## Defenses and thresholds

[Mode-specific: dilution fame threshold / registration prerequisite /
§ 512 safe harbor / invalidity / inequitable conduct / preemption /
reverse-engineering / consent / license / laches / statute of limitations.
Flag each.]

## What cuts which way — summary

| Factor | Flag | Direction (senior / accused / mixed) |
|---|---|---|
| [factor 1] | [note] | [direction] |

**Conclusion:** *This skill does not conclude.* Attorney judgment required
before acting. The factors cutting [direction] are [brief summary]; the
factors cutting [direction] are [brief summary].

## Recommended next steps

- [formal opinion from counsel / route to IP OC named in the practice profile]
- [evidence preservation and hold — if a litigation clock is running]
- [fact development needed before a decision — e.g., access logs, prosecution
  history, market studies, survey evidence]
- [routing per `~/.claude/plugins/config/claude-for-legal/ip-legal/CLAUDE.md`
  `## Enforcement posture`, if the posture is to assert]

## Citation verification

Every case, statute, registration number, claim quote, and exhibit cited here
must be verified against the authoritative source before relying on it.
Jurisdictional tests vary by circuit and change over time — confirm the
current controlling authority.
```
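
The summary table in the template can be built from records that have a
direction but no verdict field. A minimal sketch; the `Flag` class,
`summary_table`, and the sample notes (loosely based on the APEXSEED example)
are hypothetical.

```python
from dataclasses import dataclass

DIRECTIONS = {"senior", "accused", "mixed"}


@dataclass(frozen=True)
class Flag:  # hypothetical record; there is no field for a conclusion
    factor: str
    note: str
    direction: str

    def __post_init__(self):
        # Rejects anything that is not a direction, such as "infringes".
        if self.direction not in DIRECTIONS:
            raise ValueError(f"not a direction: {self.direction!r}")


def summary_table(flags):
    rows = ["| Factor | Flag | Direction (senior / accused / mixed) |",
            "|---|---|---|"]
    for f in flags:
        note = f.note.replace("|", "\\|")  # keep pipes from splitting the cell
        rows.append(f"| {f.factor} | {note} | {f.direction} |")
    return "\n".join(rows)


# Hypothetical notes, for illustration only.
print(summary_table([
    Flag("Similarity of marks", "shared APEX prefix, different suffix", "mixed"),
    Flag("Actual confusion", "none reported so far", "accused"),
]))
```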

---

## Non-lawyer gate

Before issuing the output, read `## Who's using this`. If the Role is Non-lawyer:

> This output is a research triage, not legal advice. Sending a C&D, deciding
> not to stop, filing suit, or relying on "it's fair use" based on this triage
> alone has legal consequences — including Rule 11 sanctions for a baseless
> assertion, declaratory-judgment exposure for a threatening letter, treble
> damages on the patent side, and fee awards in unfair-competition cases.
> An attorney needs to evaluate before you move.
>
> Here's a brief to bring to an attorney:
>
> [Generate a 1-page summary: the right at issue, the posture, the facts and
> evidence, the factors surfaced, the defenses flagged, and the three
> questions to ask the attorney.]
>
> If you need to find a licensed attorney, solicitor, barrister, or other authorised legal professional in your jurisdiction: your professional regulator's referral service is
> the starting point (state bar in the US, SRA/Bar Standards Board in England & Wales, Law Society in Scotland/NI/Ireland/Canada/Australia, or your jurisdiction's equivalent). For patents in the US, the attorney must be registered before the
> USPTO; for other jurisdictions, use the relevant patent office register. For trademarks, INTA maintains a directory of practitioners worldwide.

Deliver the triage alongside the brief.

---

## Output location

If matter workspaces are enabled and a matter is active, write to
`~/.claude/plugins/config/claude-for-legal/ip-legal/matters/<matter-slug>/outputs/infringe-<mode>-<subject-slug>-YYYY-MM-DD.md`.
Otherwise write to
`~/.claude/plugins/config/claude-for-legal/ip-legal/outputs/infringe-<mode>-<subject-slug>-YYYY-MM-DD.md`
and surface the path.

Append a one-line entry to the matter's `history.md` if a matter is active.
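
The two output paths differ only in the folder. A minimal sketch of building
them; the slug rule (lowercase, runs of other characters collapsed to a hyphen)
and the function names are assumptions, since this skill does not define how
`<subject-slug>` is formed.

```python
import re
from datetime import date
from pathlib import PurePosixPath

BASE = PurePosixPath("~/.claude/plugins/config/claude-for-legal/ip-legal")


def slugify(text):
    # Assumed slug rule: lowercase letters and digits joined by hyphens.
    return re.sub(r"[^a-z0-9]+", "-", text.lower()).strip("-")


def output_path(mode, subject, day, workspaces_enabled, matter_slug=None):
    """Hypothetical helper: returns the memo path (the `~` is left unexpanded)."""
    name = f"infringe-{slugify(mode)}-{slugify(subject)}-{day.isoformat()}.md"
    if workspaces_enabled and matter_slug:
        return BASE / "matters" / matter_slug / "outputs" / name
    return BASE / "outputs" / name


# The date is arbitrary, for illustration only.
path = output_path("trademark", "APEXSEED", date(2025, 1, 15), False)
print(path.name)  # infringe-trademark-apexseed-2025-01-15.md
```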

---

## Handoff to enforcement skills

If the triage output points toward an assertion and the practice profile's
posture supports it, offer:

> Want me to draft a cease-and-desist on this? Run `/ip-legal:cease-desist`.
> I'll use the flag list from this triage as the factual basis and apply the
> approval chain from your practice profile — the letter won't go anywhere
> without the approver signing off.

Or, if the mode is copyright and the accused material is hosted content:

> Want me to prepare a DMCA takedown? Run `/ip-legal:takedown`.

Do not draft the letter automatically from the triage. The decision to assert
is the approver's, not the triage's.
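
The handoff rule picks which skill to offer, never which letter to send. A
minimal sketch, assuming the takedown offer replaces the C&D offer for hosted
content; the function and parameter names are hypothetical.

```python
def handoff_offer(points_to_assertion, posture_supports, mode, hosted_content):
    """Hypothetical helper: returns a command to OFFER, or None. Drafts nothing."""
    if not (points_to_assertion and posture_supports):
        return None  # no enforcement offer
    if mode == "copyright" and hosted_content:
        # Assumption: takedown is offered instead of, not alongside, the C&D.
        return "/ip-legal:takedown"
    return "/ip-legal:cease-desist"
```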

---

## Close with the next-steps decision tree

End with the next-steps decision tree per CLAUDE.md `## Outputs`. Customize the options to what this skill just produced — the five default branches (draft the X, escalate, get more facts, watch and wait, something else) are a starting point, not a lock-in. The tree is the output; the lawyer picks.

## What this skill does not do

- **Conclude infringement or non-infringement.** Ever. The loudest guardrail.
- **Substitute for survey evidence, damages experts, or claim construction.**
- **Evaluate jurisdiction-specific defenses outside the triage's jurisdiction
  scope.** If the facts cross borders, flag that foreign-law analysis is
  required.
- **Decide fair use as a matter of law.** Fair use is fact-intensive and
  reserved for the attorney and, ultimately, the court.
- **Draft the C&D, takedown, or complaint.** Those are separate skills
  (`/ip-legal:cease-desist`, `/ip-legal:takedown`) gated by the approval
  chain in the practice profile.
- **Quote outputs to counterparties.** Privileged if the header applies.

---

## Tone

Factor-by-factor, flag-by-flag. No hedging prose. The guardrail at the top
does the scope work; the analysis does the analysis. A lawyer should leave
the output knowing exactly which factors are flagged, which defenses apply,
and what they need to do next to either assert or stand down.
