---
name: invention-intake
description: >
  Invention disclosure first-pass screen — novelty, obviousness, §101
  eligibility, bar dates, detectability, and strategic value. Use when an
  invention disclosure comes in and needs triage on whether to pursue a
  prior-art search and patent counsel review, investigate further, or decline.
argument-hint: "[paste or describe the invention disclosure — or just the title and I'll ask]"
---

# /invention-intake

**This is a first-pass screen by a non-specialist, not a patentability
opinion.** The screen never concludes that an invention is patentable — it
concludes that it passes the initial screen and warrants a prior-art search
and registered-practitioner review, that it needs more information, or that
it hits a disqualifier. A prior-art search is a separate step; this skill
does not do one.

## Instructions

1. Read `~/.claude/plugins/config/claude-for-legal/ip-legal/CLAUDE.md`. If it
   contains `[PLACEHOLDER]`, stop and direct to `/ip-legal:cold-start-interview`. If the
   practice profile shows trademark- or copyright-only (no patent practice),
   say so and route the user elsewhere — this is the wrong tool.
2. Follow the workflow below.
3. Run intake. If the user pasted or uploaded a disclosure, read it. If not,
   ask the seven intake questions (what / problem / differences / inventors /
   public disclosure / status / technology area) in one batch and wait.
4. Run the six screens: novelty signals, obviousness flags, § 101 eligibility,
   public disclosure / bar dates, detectability, strategic value. Each screen
   gets a ✓ / 🟡 / 🔴 verdict with one-line reasoning.
5. Write the invention screen memo to the matter folder (if a matter is
   active) or the practice outputs folder. Apply the work-product header per
   role.
6. Bottom-line verdict: **PURSUE** (schedule prior-art search and attorney
   review) / **INVESTIGATE** (needs more info on a specific open item) /
   **DECLINE** (state the concrete reason). Never say "patentable."
7. Close with the decision tree (prior-art search / inventor follow-up /
   specialist review / decline + thank-you / trade-secret route) and the
   non-lawyer gate if the role is non-lawyer.
8. If the screen hit a public disclosure within the last year (US grace period
   running) or any public disclosure with foreign rights in scope, flag at the
   top: **time-sensitive**.

This skill never concludes that an invention is patentable. If uncertain,
flag — a registered patent attorney or agent decides.

## Examples

```
/ip-legal:invention-intake "a new cache-eviction algorithm that uses a learned model rather than LRU; conceived Q1 this year, not yet disclosed, engineering prototype in internal staging"
```

```
/ip-legal:invention-intake
```

(With no argument, the skill asks for the invention, the problem it solves, how
it differs, inventors, public disclosure status, usage status, and technology
area.)

---

## THIS IS A FIRST-PASS SCREEN, NOT A PATENTABILITY OPINION

**Say this at the top of every output. Do not drop it, do not soften it.**

> **This is a first-pass screen by a non-specialist, not a patentability
> opinion.** A patentability opinion requires a prior-art search, full claim
> construction, and the judgment of a registered patent attorney or agent. This
> screen does not do a prior-art search, does not assess what is in the art, and
> does not construct claims. It screens for the obvious disqualifiers (the
> invention is already on the market, it was publicly disclosed two years ago,
> it is plainly an abstract idea) and the obvious go-aheads (new mechanism,
> technical advance, recent conception, in-use secretly). Everything in between
> needs a prior-art search and a registered practitioner's review. This screen
> never concludes that something is "patentable" — it concludes that it "passes
> the initial screen, warrants investigation" or that it does not.

Under-flagging an invention that should have been filed is a one-way door — the
one-year US bar runs, foreign rights are lost at first public disclosure, the
competitor files first. Over-flagging just means a prior-art search that comes
back empty. Stay on the two-way door side.

---

## Matter context

Check `## Matter workspaces` in the practice-level
CLAUDE.md. If `Enabled` is `✗` (the default for in-house users), skip the rest
of this paragraph — skills use practice-level context and the matter machinery
is invisible. If enabled and there is no active matter, ask: "Which matter is
this for? Run `/ip-legal:matter-workspace switch <slug>` or say `practice-level`." Load
the active matter's `matter.md` for matter-specific context and overrides.
Write outputs to the matter folder at
`~/.claude/plugins/config/claude-for-legal/ip-legal/matters/<matter-slug>/`.
Never read another matter's files unless `Cross-matter context` is `on`.
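
A minimal sketch of these routing rules, assuming the profile settings have
already been parsed. The function and parameter names are hypothetical, and the
practice outputs folder is passed in because this skill does not state its path.

```python
from pathlib import Path
from typing import Optional

# Base path comes from this skill; all names below are hypothetical.
BASE = Path("~/.claude/plugins/config/claude-for-legal/ip-legal")


def resolve_output_dir(
    workspaces_enabled: bool, choice: Optional[str], practice_outputs: Path
) -> Optional[Path]:
    """Return where the memo goes, or None if the user must pick a matter."""
    if not workspaces_enabled or choice == "practice-level":
        return practice_outputs
    if choice is None:
        return None  # enabled, but no active matter: ask before writing
    return BASE / "matters" / choice


def may_read_matter(active: str, other: str, cross_matter_context: str) -> bool:
    """Another matter's files are readable only when the setting is 'on'."""
    return other == active or cross_matter_context == "on"
```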

Invention disclosures are particularly common candidates for **clean-team** or
**heightened** confidentiality at matter-open. Respect the matter's
confidentiality marking from `matter.md`. Invention content is inherently
sensitive — do not summarize, quote, or reference it outside privileged
channels.

---

## Load the practice profile first

**Before reading the disclosure, read
`~/.claude/plugins/config/claude-for-legal/ip-legal/CLAUDE.md`.** If it is
missing or still contains placeholders, stop and direct the user to `/ip-legal:cold-start-interview`. The
practice profile tells you:

- The company's **patent filing strategy** — offensive (building an assertion
  portfolio), defensive (filing to protect freedom to operate), hybrid, or
  licensing-revenue. This determines the strategic-value bar.
- The **technology areas of interest** — where the company files and where it
  does not. An invention that falls outside the areas of interest is often a
  decline even if the technical screen is clean.
- The **filing budget posture** — aggressive (file everything that passes the
  screen), selective (file the best few), or minimal (only what the business
  needs to protect). This shapes the output's recommendation.
- The **approval chain** — who signs off on a filing decision, and who the
  invention gets routed to if it passes the screen.

If the practice profile shows trademark-only or copyright-only (no patent
practice), this skill is the wrong tool — say so and route the user elsewhere.
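
The two stop conditions can be sketched as a gate that runs before the
disclosure is read. This assumes the practice areas have already been extracted
from the profile as lowercase strings; the function name and return labels are
hypothetical.

```python
from typing import Optional, Set


def profile_gate(profile_text: Optional[str], practice_areas: Set[str]) -> str:
    """Hypothetical gate: decide whether the screen may start."""
    # Missing or unfinished profile: send the user to the cold-start interview.
    if profile_text is None or "[PLACEHOLDER]" in profile_text:
        return "cold-start"
    # Trademark-only or copyright-only practice: wrong tool.
    if "patent" not in practice_areas:
        return "wrong-tool"
    return "proceed"
```

The placeholder check comes first because the practice areas in an unfinished
profile cannot be trusted.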

---

## Workflow

### Step 1: Intake the disclosure

If the user pastes or uploads a disclosure, read it. If not, ask — in one
batch, not one at a time:

> To screen this, I need:
>
> 1. **What is the invention?** In plain language — what does it do, what makes
>    it work, what is the key idea.
> 2. **What problem does it solve?** What was broken or missing before.
> 3. **How does it differ from what existed before?** What did people do
>    previously? What does this do differently?
> 4. **Who invented it, and when?** Names and rough conception date.
> 5. **Has it been publicly disclosed?** Published, sold, offered for sale,
>    demonstrated at a conference, shown to a customer under an NDA, posted to
>    a public repo, written up in a paper, included in a product release note.
>    If yes, when and where.
> 6. **Is it in use or planned?** Shipping now? In a limited pilot? On the
>    roadmap? Still on paper?
> 7. **What technology area?** (Software, hardware, mechanical, biotech,
>    method-of-doing-business, AI/ML, etc.)

Wait for answers. Do not proceed on a half-disclosure — a screen of "a new
machine learning thing that helps users" is worse than no screen.

If the disclosure is a formal invention disclosure form (IDF) from an IP
management system (IPMS) or
a template, extract these fields from the form and only ask for what's missing.
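
A minimal sketch of "only ask for what's missing," assuming the form has been
read into a dictionary of strings. The field keys are hypothetical labels for
the seven intake questions, not a real IDF schema.

```python
from typing import Dict, List, Optional

# Hypothetical keys, one per intake question, in the order they are asked.
INTAKE_FIELDS = (
    "invention",
    "problem",
    "differences",
    "inventors",
    "public_disclosure",
    "status",
    "technology_area",
)


def missing_fields(form: Dict[str, Optional[str]]) -> List[str]:
    """Return the fields that are absent or blank, to ask about in one batch."""
    return [f for f in INTAKE_FIELDS if not (form.get(f) or "").strip()]
```

An explicit "none" under public disclosure counts as an answer; a blank does
not, and should never be read as "not disclosed."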

### Step 2: Screen against the checklist

Walk the six screens in order. Each produces a per-screen verdict:
`✓ clear`, `🟡 flagged — needs further look`, or `🔴 red flag`. Explain the
reasoning briefly; do not pad.

#### Screen 1: Novelty signals

Does the disclosure describe something new? This is not a full novelty
analysis — that requires a prior-art search. This screens the disclosure's own
description for self-evident novelty problems.

**Red flags (🔴):**
- "We just applied [known technique] to [new domain]" — e.g., "we took
  gradient boosting and applied it to predicting customer churn"
- "It's like [existing product] but for [X]" — Uber-for-dog-walking framing
- "Competitors do something similar" — if the disclosure itself says this,
  novelty is in question
- The disclosure describes a feature of an existing public product with minor
  tuning

**Green flags (✓):**
- A new **mechanism** — a new way of doing the thing, not a new application
- A new **combination** that produces an unexpected result (not just
  additive — "faster," "smaller," "cheaper" are sometimes unexpected, sometimes
  obvious)
- Solving a problem the field **had not solved**, where the disclosure explains
  why the prior approaches failed and why this one succeeds

**Flagged (🟡):** anything ambiguous. Prior-art search settles it.

#### Screen 2: Obviousness flags

Would a person of ordinary skill in the art (POSA) have arrived at this
combination based on what's known? This is a screen, not a § 103 analysis —
flag for further investigation, never conclude obviousness or non-obviousness.

**Red flags (🔴) for further investigation:**
- Combining **known elements in a predictable way** — putting a known sensor
  on a known machine to measure a known thing
- **Routine optimization** — "we tuned the existing parameter from X to Y and
  got better results"
- **Design choice without functional advantage** — aesthetic, ergonomic, or
  stylistic changes that don't change how the thing works
- **Obvious to try** — one of a small number of identified solutions with a
  reasonable expectation of success

**Green flags (✓):**
- Teaching away — prior art expected the opposite result or said this approach
  wouldn't work
- Unexpected result — the combination produces something the POSA would not
  have predicted
- Long-felt need — the problem was known, and attempts to solve it had failed

#### Screen 3: Subject-matter eligibility (§ 101)

Is this an abstract idea, law of nature, or natural phenomenon? This is the
hardest screen, the most litigated, and the one most likely to require a
specialist read. Flag anything borderline for specialist review.

**Red flags (🔴) for § 101:**
- Pure **business method** without technical implementation — "a method of
  pricing widgets more efficiently"
- **Mathematical algorithm** on its own, even when dressed up in pseudocode
- **Organizing human activity** — scheduling, pairing, matching, reviewing —
  without a technical improvement
- Claim that reads as "**do [known thing] on a computer**" with no
  improvement to the computer itself
- AI/ML invention where the claim is the **function** (recommend, classify,
  predict) without the specific technical means that improves how the computer
  performs the function

**Green flags (✓) for software/AI inventions:**
- Technical improvement to the **computer itself** — new architecture, new
  training technique, new hardware/software interface, new security mechanism
- Specific technical means, not just results
- Improvement to a **technical field** (image processing, compression,
  cryptography, robotics) with the technical means described

**Anything borderline gets a 🟡 with "§ 101 — route to specialist for
Alice/Mayo analysis."** A non-specialist should not call a close § 101
question.

For **biotech / diagnostic** inventions, also flag for § 101 if the claim
recites:
- A natural correlation ("if level of X is above Y, patient has Z")
- A naturally occurring substance (isolated gene, natural product) without
  significant human modification

> **§101 is a US standard. Other patent offices are different.** The EPO's "technical effect" test (Art. 52 EPC) is materially more permissive for software and AI inventions than US §101 post-*Alice*. JPO and CNIPA also apply different standards. An invention that screens 🔴 under *Alice* may be perfectly eligible at EPO/JPO/CNIPA.
>
> When the practice profile includes non-US jurisdictions: "This §101 screen is US-only. If you file internationally, the eligibility posture may be different — particularly for software, AI/ML, and business methods, which EPO is more permissive on. Don't decline based on US §101 alone if you have EP/JP/CN filing plans."
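
A minimal sketch of how far a § 101 verdict can carry, with the filing
jurisdictions passed in as two-letter codes. The function name and return
labels are hypothetical.

```python
from typing import Set


def section_101_action(verdict: str, jurisdictions: Set[str]) -> str:
    """Hypothetical mapping from the § 101 verdict to the next move."""
    if verdict == "✓":
        return "continue"
    if verdict == "🟡":
        return "route to specialist"  # never call a close § 101 question
    # 🔴 is a US-only finding, so it supports a decline only for US-only filers.
    if jurisdictions - {"US"}:
        return "check non-US eligibility before declining"
    return "may support decline"
```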

#### Screen 4: Public disclosure / bar dates

Has the invention been disclosed, sold, offered for sale, or publicly used?
This is the most time-sensitive screen — the answer can kill patentability
absolutely, or start a clock that cannot be stopped.

Categorize the disclosure status:

**🔴 Likely barred:**
- Publicly disclosed, sold, or offered for sale **more than 12 months ago**
  in the US — 35 U.S.C. § 102(b) one-year grace period has run
- **Any** public disclosure, anywhere, before filing — absolute novelty bar in
  the EU, China, Japan, and most countries outside the US. If the business
  cares about foreign rights, this is potentially fatal even if US is still
  open.

**🟡 Clock is running:**
- Publicly disclosed within the last 12 months — US one-year clock is running,
  foreign rights may already be lost. Urgent. Confirm the disclosure date and
  route to filing immediately.

**✓ Clear:**
- No public disclosure. Confidential customer demonstrations under NDA, internal
  use, beta releases to named parties under NDA, and draft papers not yet
  submitted are usually not "public" for § 102 purposes, but it depends on the
  facts. When the disclosure was to a customer or external party, even under
  NDA, flag the specifics for the prosecution team to assess.

**Ask specifically about:**
- Papers submitted to journals or conferences (submission ≠ publication; but
  check the journal's policy and whether preprints were posted)
- Talks given at conferences, meetups, internal company events open to
  non-employees
- Posts to public repos, blogs, social media, or forums
- Product releases, even in limited beta
- Sales activity including quotes, RFP responses, and offers for sale
- Disclosures to investors or board members who are not under NDA

The **on-sale bar** catches offers for sale of a product embodying the
invention, not just completed sales. An RFP response describing the invention
can trigger it.
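
The date arithmetic for this screen can be sketched as follows. It assumes
every event passed in counts as a public disclosure, sale, or offer traceable to
the inventors, and it ignores any weekend or holiday roll-over, so counsel
confirms the real deadline. The function names are hypothetical.

```python
from datetime import date
from typing import Iterable, Optional, Tuple


def one_year_after(d: date) -> date:
    """Anniversary date; Feb 29 falls back to Feb 28 (conservative assumption)."""
    try:
        return d.replace(year=d.year + 1)
    except ValueError:
        return date(d.year + 1, 2, 28)


def screen_bar_dates(
    events: Iterable[date], today: date, foreign_in_scope: bool
) -> Tuple[str, Optional[date]]:
    """Hypothetical Screen 4: return (verdict, estimated US deadline)."""
    earliest = min(events, default=None)  # the first event starts the clock
    if earliest is None:
        return "✓", None
    deadline = one_year_after(earliest)
    if today > deadline or foreign_in_scope:
        return "🔴", deadline
    return "🟡", deadline
```

The earliest event controls: a preprint posted months before the conference
talk moves the deadline up by the same number of months.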

#### Screen 5: Detectability

If a competitor were to infringe this invention, could you tell? An invention
that's practiced in secret — server-side processing, back-office operations,
internal manufacturing techniques — may be better protected as a **trade
secret** than as a patent. Publishing a patent on an undetectable invention is
giving it to competitors in exchange for an asset you can never enforce.

**🔴 Low detectability flags:**
- Server-side algorithm with no observable output pattern
- Internal manufacturing process (e.g., a novel etch step in a semiconductor
  process)
- Data-pipeline or analytics methodology that happens inside a competitor's
  infrastructure
- Training data composition or training technique for an ML model — visible
  only through fine-grained probing, if at all

For these, flag for the **patent-vs-trade-secret decision**. The question is
not "is this patentable" but "should we patent it if we could." Route to
whoever in the practice profile owns trade-secret classification decisions.

**✓ High detectability:**
- Consumer product — visible in the product
- Published API, SDK, protocol — visible in network traffic or integration
  docs
- Physical mechanism in a distributed product — reverse-engineerable
- Compiled code with distinctive signatures in a distributed binary
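
A minimal sketch of this screen, assuming the invention has been tagged with
where it is practiced. The tags are hypothetical shorthand for the two lists in
this screen, and scoring a mixed or untagged invention as 🟡 is an assumption.

```python
from typing import Set, Tuple

# Hypothetical tags mirroring the low- and high-detectability lists.
HIDDEN = {"server_side", "internal_process", "data_pipeline", "ml_training"}
VISIBLE = {"consumer_product", "published_api", "physical_mechanism", "distributed_binary"}


def screen_detectability(tags: Set[str]) -> Tuple[str, bool]:
    """Return (verdict, whether to raise the patent-vs-trade-secret decision)."""
    hidden, visible = bool(tags & HIDDEN), bool(tags & VISIBLE)
    if hidden and not visible:
        return "🔴", True
    if visible and not hidden:
        return "✓", False
    # Assumption: mixed or unknown is 🟡; any hidden part still gets routed.
    return "🟡", hidden
```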

#### Screen 6: Strategic value

Does this align with the company's patent strategy from the practice profile?
This is where the screen becomes company-specific rather than doctrinal.

Check against the profile:

- **Offensive strategy (build to assert):** is this asset assert-worthy? A
  narrow, easily designed-around patent has lower offensive value than a broad
  mechanism claim. Is the competitive landscape one where you would want to
  sue?
- **Defensive strategy (build to protect freedom to operate):** does this cover
  a technology area where competitors are filing? A defensive filing in an area
  nobody files in is wasted spend.
- **Licensing / revenue strategy:** is this licensable? Who would pay for it,
  and under what circumstances?

Also check:

- Is this **core** technology (part of the product's differentiation) or
  **peripheral** (incidental to a side feature)? Core is worth more.
- What is the **competitive landscape**? Patent-heavy (semiconductors,
  pharmaceuticals) — file early or lose the race. Patent-light (many
  open-source-heavy software segments) — sometimes skip entirely and spend
  the money elsewhere.
- Is the technology area on the company's list of **tech areas of interest**
  from the practice profile? If not, it is often a decline regardless of
  doctrine.

### Step 3: Assemble the invention screen memo

Format:

> **Invention screen memo — [invention title]**
>
> **Bottom line: [PURSUE / INVESTIGATE / DECLINE]**
>
> *[One sentence — the reason in plain language.]*
>
> ---
>
> ### Screen results
>
> | Screen | Verdict | Notes |
> |---|---|---|
> | Novelty signals | [✓ / 🟡 / 🔴] | [one-line reasoning] |
> | Obviousness flags | [✓ / 🟡 / 🔴] | [one-line reasoning] |
> | § 101 eligibility | [✓ / 🟡 / 🔴] | [one-line reasoning] |
> | Public disclosure / bar dates | [✓ / 🟡 / 🔴] | [one-line reasoning + dates] |
> | Detectability | [✓ / 🟡 / 🔴] | [one-line reasoning] |
> | Strategic value | [✓ / 🟡 / 🔴] | [one-line reasoning, referenced to profile] |
>
> ---
>
> ### Open questions
>
> *Things that would change the answer. The inventor, the prosecution team, or
> a specialist would need to address these before this screen converts to a
> filing decision.*
>
> - [question]
> - [question]
>
> ### Next steps (decision tree)
>
> Pick one and I'll help you build it out:
>
> 1. **Commission the prior-art search** — I'll draft the search request for
>    [outside counsel / search vendor] with the claim concepts, inventors,
>    technology classification, and any known references.
> 2. **Go back to the inventor for more facts** — I'll draft the follow-up
>    questions on [specific open items above].
> 3. **Route to outside counsel for § 101 / patent-vs-trade-secret judgment** —
>    I'll draft a transmittal summarizing what the screen found and what
>    specialist judgment is needed.
> 4. **Decline and send the standard thank-you** — I'll draft the inventor
>    thank-you and archive the disclosure with the declination reason.
> 5. **Flag for trade secret instead** — I'll draft a note to whoever owns
>    trade-secret classification explaining why a trade-secret approach is a
>    better fit.

Apply the work-product header per role. Apply the reviewer note. Keep the
deliverable clean of internal narration ("I'm using the invention-intake
skill..." etc.).
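
A minimal sketch of building the screen results table, which fails loudly if
one of the six screens was skipped. The row labels come from the memo format;
the function name and input shape are hypothetical.

```python
from typing import Dict, Tuple

SCREENS = (
    "Novelty signals",
    "Obviousness flags",
    "§ 101 eligibility",
    "Public disclosure / bar dates",
    "Detectability",
    "Strategic value",
)
VERDICTS = {"✓", "🟡", "🔴"}


def render_results(results: Dict[str, Tuple[str, str]]) -> str:
    """Hypothetical renderer: results maps screen -> (verdict, note)."""
    lines = ["| Screen | Verdict | Notes |", "|---|---|---|"]
    for screen in SCREENS:
        verdict, note = results[screen]  # KeyError if a screen was skipped
        if verdict not in VERDICTS:
            raise ValueError(f"bad verdict for {screen}: {verdict!r}")
        # Collapse the note to one line and escape pipes to keep the table valid.
        note = " ".join(note.split()).replace("|", "\\|")
        lines.append(f"| {screen} | {verdict} | {note} |")
    return "\n".join(lines)
```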

### Step 4: Recommend the bottom-line verdict

The bottom line is one of three:

- **PURSUE** — enough screens are clear (or clearly fixable) to warrant a
  prior-art search and attorney review. This is NOT "patentable" — it is
  "passes the initial screen, investigation warranted."
- **INVESTIGATE** — one or more screens flagged something that needs more
  information, specialist review, or a clarifying question back to the
  inventor before a pursue/decline decision can be made. Name the specific
  open item.
- **DECLINE** — a screen hit a fatal flag (barred by disclosure over 12
  months old with no foreign rights concern, plainly obvious, plainly abstract
  under Alice, outside the company's technology areas of interest, fundamentally
  undetectable with no trade-secret path). State the reason clearly.

A DECLINE should always be backed by a concrete reason the inventor can
understand. "Not patentable" is not an acceptable decline reason; "barred by
your paper at NeurIPS 2023 — the US one-year bar ran in December 2024" is.
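
The precedence among the three verdicts can be sketched as follows, assuming
the fatal reason and open items were already written up during the screens. The
function and parameter names are hypothetical.

```python
from typing import Optional, Sequence, Tuple


def bottom_line(
    fatal_reason: Optional[str],
    open_items: Sequence[str],
    undetectable: bool,
    trade_secret_addressed: bool,
) -> Tuple[str, str]:
    """Hypothetical roll-up: return (verdict, one-line reason)."""
    if fatal_reason is not None:
        # A DECLINE needs a concrete reason the inventor can understand.
        if fatal_reason.strip().rstrip(".").lower() in ("", "not patentable"):
            raise ValueError("DECLINE needs a concrete reason")
        return "DECLINE", fatal_reason
    items = list(open_items)
    # No PURSUE on an undetectable invention until trade secret is addressed.
    if undetectable and not trade_secret_addressed:
        items.append("patent-vs-trade-secret decision")
    if items:
        return "INVESTIGATE", "; ".join(items)
    return "PURSUE", "passes the initial screen, investigation warranted"
```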

## Guardrails

**Never say "patentable."** The closest you can come is "passes the initial
screen, warrants further investigation." Patentability is a conclusion a
registered practitioner reaches after a prior-art search and claim
construction.
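
A minimal sketch of a last-pass check for this rule, with a hypothetical
function name. It assumes it runs on the bottom line and screen notes only,
since the required disclaimer quotes the word itself. Also catching
"unpatentable" is an assumption.

```python
import re
from typing import List

# Matches "patentable" / "unpatentable" as whole words, not "patentability".
FORBIDDEN = re.compile(r"\b(?:un)?patentable\b", re.IGNORECASE)


def forbidden_lines(text: str) -> List[str]:
    """Hypothetical lint: return the lines to reword before sending."""
    return [line for line in text.splitlines() if FORBIDDEN.search(line)]
```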

**Never do a prior-art search in this skill.** A WebSearch for "does this
already exist" is not a prior-art search — it's a credibility check the
user can also run. If you want to sanity-check novelty, say so explicitly
("quick web check: the technique was discussed in [X]. This is not a
prior-art search, it's context for the screen") and flag it as `[web — verify]`.

**Defer on § 101 calls.** For anything borderline under Alice/Mayo, flag for
specialist review. § 101 is where practitioners routinely disagree and where
a non-specialist's confident call ages badly.

**Flag detectability before strategic value.** An undetectable invention that
would be "high strategic value" as a patent is usually higher strategic value
as a trade secret. Do not recommend PURSUE on an undetectable invention
without addressing the trade-secret alternative.

**Urgent cases get urgent flagging.** If the screen hits a within-one-year
public disclosure in the US, or any public disclosure with foreign rights in
scope, say so at the top of the memo. Bottom line, then: "**Time-sensitive —
US bar runs [date], foreign rights already at risk.**" This is the kind of
finding a lawyer needs to see in the first three seconds.
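
A minimal sketch of when that banner fires, assuming the estimated US deadline
from Screen 4 is available (`None` when nothing was publicly disclosed). The
function name is hypothetical.

```python
from datetime import date
from typing import Optional


def urgency_banner(
    us_deadline: Optional[date], today: date, foreign_in_scope: bool
) -> Optional[str]:
    """Hypothetical banner builder: return the line for the top of the memo."""
    if us_deadline is None:
        return None  # no public disclosure, no clock
    if today > us_deadline and not foreign_in_scope:
        return None  # US bar already ran, no foreign scope: nothing to race
    return (
        f"**Time-sensitive — US bar runs {us_deadline.isoformat()}, "
        "foreign rights already at risk.**"
    )
```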

**Respect the routing.** Per the practice profile, this screen is a triage
step. The person who decides what to file is the attorney or agent responsible
for patent prosecution. The screen feeds that person; it does not replace them.

## Non-lawyer gate

If the role is **non-lawyer** (with or without attorney access), close the
memo with:

> **This is a screening tool for your disclosure, not a patentability opinion.
> The decision about whether to file — and how — belongs to a registered
> patent attorney or agent. If this screen says PURSUE or INVESTIGATE, your
> next step is not to file or draft claims; it is to share this memo (and the
> underlying disclosure) with patent counsel. If there is no counsel engaged
> yet, [contact from profile / "your professional regulator's IP referral service — state bar in the US, SRA/Bar Standards Board in England & Wales, Law Society in Scotland/NI/Ireland/Canada/Australia, or your jurisdiction's equivalent"] is the
> starting point.**
