---
name: ip-clause-review
description: >
  Review the IP clauses in an agreement — assignment, ownership, license
  grants, warranties, indemnities. Use when reviewing IP terms in employment,
  consulting, SOW, vendor, or licensing agreements, when asked to check the
  assignment language or license scope, or when an agreement with IP
  provisions is pasted or attached.
argument-hint: "[file path | Drive link | paste text]"
---

# /ip-clause-review

Reviews the IP clauses in an agreement against the practice profile in `~/.claude/plugins/config/claude-for-legal/ip-legal/CLAUDE.md`. Flags assignment gaps, ownership ambiguity, license-scope issues, and IP warranty/indemnity problems. Produces a memo with per-clause findings, prioritized by risk, with suggested redline language where appropriate.

## Instructions

1. **Load `~/.claude/plugins/config/claude-for-legal/ip-legal/CLAUDE.md`.** If placeholders are present, stop and prompt: "Run `/ip-legal:cold-start-interview` first. I need to learn your practice profile before I can review IP clauses against it."

2. **Get the agreement** from a file path, Drive link, or pasted text. If none is provided, ask.

3. **Follow the workflow below.** In particular:
   - Establish the agreement type and which side the company is on for IP (granting / receiving / both). The side question is per-document, not a one-time setup answer.
   - Run the assignment gap check first if the agreement is an employment, consulting, SOW, or work-for-hire document.
   - Produce per-clause findings prioritized by risk.
   - Check cross-clause consistency, not just clause-by-clause.
   - Note jurisdiction implications (moral rights, work-for-hire, implied license, patent indemnity).

4. **Output the memo** per the template below — work-product header first, bottom line, assignment gap check, clauses by severity, consistency flags, jurisdiction note, approval routing.

5. **Respect the decision posture.** When a clause could be read to allocate IP either way, flag for attorney review and surface the factors cutting both ways. Never silently decide a subjective allocation question.

## Examples

```
/ip-legal:ip-clause-review ~/Documents/vendor-sow.pdf
/ip-legal:ip-clause-review https://docs.google.com/document/d/...
/ip-legal:ip-clause-review
```

---

## Matter context

**Matter context.** Check `## Matter workspaces` in the practice-level CLAUDE.md. If `Enabled` is `✗` (the default for in-house users), skip the rest of this paragraph — skills use practice-level context and the matter machinery is invisible. If enabled and there is no active matter, ask: "Which matter is this for? Run `/ip-legal:matter-workspace switch <slug>` or say `practice-level`." Load the active matter's `matter.md` for matter-specific context and overrides. Write outputs to the matter folder at `~/.claude/plugins/config/claude-for-legal/ip-legal/matters/<matter-slug>/`. Never read another matter's files unless `Cross-matter context` is `on`.
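
The branching above can be sketched as a small decision function. This is a minimal illustration, assuming the `Enabled`, active-matter, and `Cross-matter context` values have already been read from the practice-level CLAUDE.md. The function names and the `acme-sow` slug are hypothetical.

```python
from pathlib import Path
from typing import Optional

# Call .expanduser() on a returned path before writing to it.
BASE = Path("~/.claude/plugins/config/claude-for-legal/ip-legal")


def resolve_context(enabled: bool, active_matter: Optional[str]) -> tuple[str, Optional[Path]]:
    """Hypothetical helper: return (mode, matter output folder or None)."""
    if not enabled:
        # Matter workspaces are off, so only practice-level context applies.
        return "practice-level", None
    if active_matter is None:
        # Enabled with no active matter: ask the user instead of guessing.
        return "ask", None
    if active_matter == "practice-level":
        # The user answered the prompt by opting out of a matter.
        return "practice-level", None
    return "matter", BASE / "matters" / active_matter


def may_read(active_matter: str, target_matter: str, cross_matter_on: bool) -> bool:
    """Hypothetical helper: other matters are readable only with cross-matter context on."""
    return target_matter == active_matter or cross_matter_on


mode, folder = resolve_context(True, "acme-sow")  # "acme-sow" is a made-up slug
```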

---

## Purpose

Read the IP clauses in an agreement and tell the lawyer what each one does, how it deviates from market or from the team's standard position, what the risk is, and — where appropriate — the specific redline to propose. The goal is a memo the lawyer can act on in one pass.

**The highest-stakes clauses in most agreements are IP ownership and assignment.** They are hard to fix later. A failure to get a clean assignment in an employment or consulting agreement surfaces in M&A diligence, in financing, and in litigation, sometimes years after the agreement was signed. If assignment language is weak or missing in a document that should have it, flag it loudly at the top of the memo rather than burying it as one line item among many.

## Precondition: load the practice profile

**Before reading the agreement, read `~/.claude/plugins/config/claude-for-legal/ip-legal/CLAUDE.md`.** If it is missing or still contains placeholders, stop and run `/ip-legal:cold-start-interview`. The practice profile tells you:

- The jurisdiction footprint, which affects whether moral rights waivers are enforceable, whether work-for-hire applies, whether implied assignment fills a gap, and how broad license grants can be
- Who approves deviations and at what severity
- The work-product header to prepend to outputs
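
A rough sketch of this precondition as a hard gate: a missing profile and an unfinished profile both stop the review. Placeholders look like `[PLACEHOLDER ...]`, and `load_profile` is a hypothetical name.

```python
import re
from pathlib import Path

# Unfilled fields are marked like "[PLACEHOLDER]" or "[PLACEHOLDER — e.g., ...]".
PLACEHOLDER = re.compile(r"\[PLACEHOLDER[^\]]*\]")
STOP_MESSAGE = "Run `/ip-legal:cold-start-interview` first."


def load_profile(path: Path) -> str:
    """Hypothetical helper: return the profile text, or raise if it is not usable."""
    path = path.expanduser()
    if not path.is_file():
        raise RuntimeError(STOP_MESSAGE)
    text = path.read_text(encoding="utf-8")
    if PLACEHOLDER.search(text):
        # A half-filled profile is treated the same as a missing one.
        raise RuntimeError(STOP_MESSAGE)
    return text
```

Raising instead of returning a partial profile keeps the review from running against default positions the team never chose.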

## Workflow

### Step 1: Orient

Read the whole agreement once, fast. Answer:

| Question | Answer |
|---|---|
| What kind of agreement is this? | Employment / consulting or SOW / vendor MSA / in-license / out-license / collaboration or JDA / settlement / acquisition or asset purchase / other |
| Which side are we on for IP? | Granting rights or receiving them / assigning IP or acquiring it / licensor or licensee |
| Who is the counterparty? | Name, and sophistication — individual, startup, BigCo |
| Is there consideration flowing for the IP specifically? | Salary, fee, royalty, upfront payment, equity, none |
| What are the governing law and venue? | What the agreement says, and whether our practice profile flags that jurisdiction as standard, escalate, or never |

The side question is per-document, not a one-time setup answer. In-house counsel is on the "receiving" side when reviewing an employment agreement and on the "granting" side when reviewing an out-license the same day. The review posture inverts with the side.

If the side is ambiguous (a collaboration agreement where both parties contribute and both receive rights, a reseller agreement with flow-through IP), ask:

> Which side is [company] on for this agreement's IP? Granting rights, receiving rights, or both? If both, I'll review each direction separately.
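
One way to picture how the orientation answers drive the rest of the review is the sketch below. It assumes the agreement type and side are already reduced to short labels; `review_plan` and `expects_assignment` are hypothetical names, the latter standing in for any other document where the company should receive an assignment.

```python
from typing import Optional

# Assumed labels for the agreement types that trigger the assignment gap check.
GAP_CHECK_TYPES = {"employment", "consulting", "sow", "work-for-hire"}
DIRECTIONS = {
    "granting": ["granting"],
    "receiving": ["receiving"],
    "both": ["granting", "receiving"],  # each direction is reviewed separately
}


def review_plan(agreement_type: str, side: Optional[str], expects_assignment: bool = False) -> list[str]:
    """Hypothetical helper: list the review passes in order."""
    if side is None:
        # An ambiguous side is a question for the user, not a guess.
        return ["ask which side"]
    plan = []
    if agreement_type in GAP_CHECK_TYPES or expects_assignment:
        plan.append("assignment gap check")  # always runs first when it applies
    plan += [f"clause review ({direction})" for direction in DIRECTIONS[side]]
    plan += ["cross-clause consistency", "jurisdiction note", "assemble memo"]
    return plan
```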

### Step 2: Assignment gap check (highest priority)

Check the assignment language first if the agreement is an employment agreement, consulting agreement, SOW, work-for-hire contract, or anything else where the company should receive an assignment of the counterparty's IP in work product.

Look for:

- **Present-tense assignment** ("hereby assigns" or "hereby irrevocably assigns and agrees to assign"). A bare "agrees to assign" is a promise to assign, not an assignment, and can require a second document to perfect.
- **Scope.** Does it cover all IP created in the course of the engagement, only IP related to the company's business, or only IP created using company resources? Narrow scope is a gap if work product is expected to range broadly.
- **Moral rights waiver.** EU member states, Canada, and many other jurisdictions recognize moral rights; the US recognizes only a narrow version for visual art. If the agreement is governed by the law of a moral-rights jurisdiction, or has a counterparty in one, a waiver or non-assertion covenant matters.
- **Further assurances** clause — counterparty agrees to sign whatever else is needed to perfect the assignment later.
- **Pre-existing IP carveout** — what does the counterparty exclude from the assignment, and is that list specific or open-ended?

If any of the above is missing or weak, flag at the top of the memo with a 🔴 or 🟠 severity and a specific redline.

```markdown
## ⚠️ ASSIGNMENT GAP

**Section [X]** assigns IP in the work product, but: [specific issue — e.g.,
"'agrees to assign' rather than 'hereby assigns,'" or "no moral rights waiver
and governing law is France," or "no carveout list is provided and the
counterparty has pre-existing platform IP"].

**Risk:** This is the kind of gap that surfaces in M&A diligence years later.
The counterparty (or a successor) may have residual rights in work product we
thought we owned.

**Proposed redline:**
> "[specific replacement language]"

**Escalation:** Per `~/.claude/plugins/config/claude-for-legal/ip-legal/CLAUDE.md`, assignment-scope gaps escalate to [approver].
```
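
The wording checks in this step can be approximated with a keyword screen, sketched here to show the difference between a present assignment and a bare promise to assign. The patterns, the `screen_assignment` name, and the sample clause are assumptions for illustration; a screen like this only points at text to read.

```python
import re

# "hereby assigns" is a present assignment; "agrees to assign" alone is only a promise.
PRESENT = re.compile(r"\bhereby\s+(?:irrevocably\s+)?assigns?\b", re.IGNORECASE)
PROMISE = re.compile(r"\b(?:agrees?\s+to|shall|will)\s+assign\b", re.IGNORECASE)

# Assumed keywords; real agreements use many other phrasings.
COMPANION_TERMS = {
    "moral rights waiver": r"\bmoral\s+rights\b",
    "further assurances": r"\bfurther\s+assurances?\b",
    "pre-existing IP carveout": r"\b(?:pre-existing|background|prior)\s+(?:IP|intellectual\s+property|inventions?)\b",
}


def screen_assignment(text: str) -> list[str]:
    """Hypothetical helper: return candidate gaps for attorney review."""
    flags = []
    if not PRESENT.search(text):
        if PROMISE.search(text):
            flags.append("promise to assign only")
        else:
            flags.append("no assignment language found")
    for label, pattern in COMPANION_TERMS.items():
        if not re.search(pattern, text, re.IGNORECASE):
            flags.append(f"no {label} language found")
    return flags


# Made-up clause: a bare promise plus a further assurances heading.
clause = "Consultant agrees to assign all work product. Further Assurances: Consultant will sign documents."
flags = screen_assignment(clause)
```

The screen does not test scope, and a keyword match says nothing about whether the clause is adequate. Both still require reading the clause.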

> **Can the assignment convey AI-generated content?** *Thaler v. Perlmutter* and the Copyright Office's 2023 AI registration guidance suggest that AI-generated works without any human authorship may not be copyrightable, though the boundaries remain unclear and this area is evolving. If the contractor uses AI for substantial portions of the deliverables, the copyright status of those portions is uncertain — and an assignment clause can only convey rights that exist.
>
> Check: does the agreement have an AI-use disclosure obligation? A representation about the role of AI in the deliverables? A mechanism to identify which portions are AI-assisted vs. human-authored?
>
> If absent and AI-assisted creation is foreseeable (consulting, development, content creation, design): 🟠 High. "The assignment clause is well-drafted but there's no AI-use disclosure. The copyright status of AI-generated content is unsettled, and without a disclosure obligation you won't know which portions are affected. Add an AI-use representation and a disclosure obligation." `[review — copyright status of AI-generated works is an evolving area; verify against current Copyright Office guidance and case law]`

> **AI-assisted inventorship.** A patent filed with incorrect inventorship is unenforceable. If a consultant uses AI tools that contribute to an inventive concept, the inventorship question is unsettled and the patent is at risk. For any agreement with patent assignment provisions covering potentially patentable work product:
>
> Check: does the agreement have an AI-use representation? A process for determining inventorship where AI contributed? A disclosure obligation about AI use in the inventive process?
>
> If absent: flag. "Patent assignment without an AI-use representation. If AI tools contributed to the inventive concept, inventorship determination is complicated and an incorrectly-attributed patent is unenforceable. Add an AI-use representation and inventorship protocol."
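
The two AI checks share most of their inputs, which a short sketch makes visible. It assumes the provisions found in the agreement are recorded as labels, and it reads "absent" as "any one provision is missing"; the labels and the `ai_flags` name are hypothetical.

```python
# Work types where AI-assisted creation is treated as foreseeable.
AI_FORESEEABLE = {"consulting", "development", "content creation", "design"}

# Hypothetical labels for the provisions each check looks for.
COPYRIGHT_CHECKS = {"ai_disclosure", "ai_representation", "portion_tracking"}
INVENTORSHIP_CHECKS = {"ai_disclosure", "ai_representation", "inventorship_process"}


def ai_flags(work_type: str, assigns_patents: bool, provisions: set[str]) -> list[tuple[str, list[str]]]:
    """Hypothetical helper: return (flag, missing provisions) pairs."""
    flags = []
    # Assumption: one missing provision is enough to raise the flag.
    missing = COPYRIGHT_CHECKS - provisions
    if work_type in AI_FORESEEABLE and missing:
        flags.append(("High: AI-generated content", sorted(missing)))
    missing = INVENTORSHIP_CHECKS - provisions
    if assigns_patents and missing:
        # No fixed severity is set for this check, so none is attached here.
        flags.append(("Flag: AI-assisted inventorship", sorted(missing)))
    return flags


result = ai_flags("development", True, {"ai_representation"})
```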

### Step 3: Clause-by-clause review

For every IP-relevant clause, produce a block. The clauses to look for:

- **Assignment / work-for-hire** — who owns what's created under the agreement
- **Ownership of deliverables** — distinct from assignment; often states the output of the engagement
- **Improvements and derivatives** — who owns improvements to pre-existing IP, who owns derivative works
- **Background IP vs. foreground IP** — does the agreement define pre-existing IP and newly-created IP separately, and license the background IP to the extent needed?
- **License grants** — scope, exclusivity, territory, field of use, sublicensability, term, termination triggers, royalty or fee structure
- **IP warranties** — non-infringement of third-party rights, authority to grant, original work
- **IP indemnities** — scope, cap, procedure, exclusions (user modifications, combinations, unauthorized use)
- **Moral rights waiver** — jurisdiction-dependent
- **Open source representations** — representations about what OSS is and is not embedded in deliverables
- **Trademark use** — any grant or restriction on use of the other party's marks; brand guidelines; quality control for licensor
- **Confidentiality / trade secrets** — treatment of trade secret material, reasonable measures, return or destruction, post-term obligations

For each clause present, produce:

```markdown
### [Section X.X]: [Clause name]

**What it says:** [plain-English summary, one or two sentences]

**What's market (for this agreement type, this side, this jurisdiction):**
[brief reference point]

**Risk:** 🔴 Critical | 🟠 High | 🟡 Medium | 🟢 Low

**Why it matters:** [one or two sentences — what goes wrong for the business
if this stays as-is]

**Proposed redline (if needed):**
> "[specific replacement language]"

**Decision call:** [If uncertain whether the clause achieves the intended IP
allocation, flag for attorney review and state the factors cutting both
ways. Do not silently decide a subjective allocation question.]
```

**Severity calibration:**

| Level | Means |
|---|---|
| 🔴 Critical | Don't sign without fixing. Assignment gap in a document that should have one. Unlimited license where a narrow one was intended. Exclusive grant where non-exclusive was intended. |
| 🟠 High | Strongly push; escalate if they won't move. Ambiguous scope, missing moral rights waiver in a moral rights jurisdiction, missing further assurances, narrow indemnity. |
| 🟡 Medium | Push in first round; accept if it's the last open item. Cosmetic but imprecise language, survival periods shorter than standard. |
| 🟢 Low | Note it, don't spend capital. A stylistic deviation that doesn't change the allocation. |
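
These levels also set the order of the clause blocks and the issue counts in the memo. A minimal sketch of both, assuming each block is stored as a record; `Finding`, `by_severity`, `issues_line`, and the sample findings are hypothetical.

```python
from collections import Counter
from dataclasses import dataclass
from enum import IntEnum


class Severity(IntEnum):
    # Lower values sort first, giving Critical -> Low order.
    CRITICAL = 0
    HIGH = 1
    MEDIUM = 2
    LOW = 3


ICONS = {Severity.CRITICAL: "🔴", Severity.HIGH: "🟠", Severity.MEDIUM: "🟡", Severity.LOW: "🟢"}


@dataclass
class Finding:
    """Hypothetical record for one clause block."""
    section: str
    clause: str
    severity: Severity


def by_severity(findings: list[Finding]) -> list[Finding]:
    # sorted() is stable, so document order is kept within each level.
    return sorted(findings, key=lambda finding: finding.severity)


def issues_line(findings: list[Finding]) -> str:
    # Counter returns 0 for levels with no findings, so all four always appear.
    counts = Counter(finding.severity for finding in findings)
    return "**Issues:** " + " ".join(f"{counts[level]}{ICONS[level]}" for level in Severity)


# Made-up findings for illustration.
findings = [
    Finding("9.1", "IP indemnity", Severity.HIGH),
    Finding("4.2", "Assignment", Severity.CRITICAL),
    Finding("11.3", "Further assurances", Severity.HIGH),
]
```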

### Step 4: Cross-clause consistency

IP clauses fail as a system: each one can read correctly alone and still leave a gap when read together. Check:

- **Does the license grant match the scope of what's being licensed?** (A license to "use" the deliverable is narrower than a license to "use, modify, and create derivative works.")
- **Do the warranties cover everything the grant covers?** (A warranty of non-infringement limited to patents, in a license that also covers copyrights and trade secrets, leaves gaps.)
- **Does the indemnity cover what the warranty promises?** (A warranty without indemnity is a promise without a remedy.)
- **Does termination pull the license back?** (Or does a paid-up license survive termination? Either is defensible — the question is whether it matches intent.)
- **Is the IP allocation consistent between this agreement and any related SOW, order form, or side letter?** Flag conflicts.
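
The grant, warranty, and indemnity checks reduce to set differences, and the related-document check reduces to finding assets with more than one stated owner. A minimal sketch, assuming coverage and ownership have already been extracted from the clauses; the function names and the MSA/SOW allocation are hypothetical.

```python
from collections import defaultdict


def coverage_gaps(granted: set[str], warranted: set[str], indemnified: set[str]) -> dict[str, list[str]]:
    """Hypothetical helper: rights that drop out between one clause and the next."""
    return {
        "granted but not warranted": sorted(granted - warranted),
        "warranted but not indemnified": sorted(warranted - indemnified),
    }


def allocation_conflicts(documents: dict[str, dict[str, str]]) -> list[str]:
    """Hypothetical helper: assets that related documents allocate to different owners."""
    owners = defaultdict(set)
    for allocation in documents.values():
        for asset, owner in allocation.items():
            owners[asset].add(owner)
    return sorted(asset for asset, names in owners.items() if len(names) > 1)


# A patent-only warranty in a license that also covers copyrights and trade secrets.
gaps = coverage_gaps({"patent", "copyright", "trade secret"}, {"patent"}, {"patent"})

# Made-up allocation: the MSA and the SOW disagree about improvements.
conflicts = allocation_conflicts({
    "MSA": {"deliverables": "company", "improvements": "company"},
    "SOW": {"deliverables": "company", "improvements": "vendor"},
})
```

Whether a license should survive termination turns on the parties' intent, so the sketch leaves that question out.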

### Step 5: Jurisdiction note

IP rules are jurisdiction-specific in ways that change the outcome. Flag if the agreement implicates any of these:

- **Moral rights** — EU member states, Canada, much of the civil-law world recognize moral rights (paternity, integrity) that may not be fully assignable or waivable. US recognition is narrow (VARA, for visual art).
- **Work-for-hire** — US doctrine is statutory (17 U.S.C. § 101) and only applies to enumerated categories for independent contractors. UK implies assignment in the employment context but not always for contractors. Civil-law jurisdictions handle this differently again.
- **Implied license** — common-law jurisdictions may read in an implied license where the written grant is silent. Civil-law jurisdictions tend not to.
- **Patent indemnity exclusions** — combinations, modifications, and user supply of accused features are standard US exclusions; the interaction with EU patent and UPC is still developing.

State what jurisdiction the agreement is governed by, and whether the practice profile flags that jurisdiction as standard, escalate, or never.
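
A small sketch of that lookup, assuming the profile's jurisdiction footprint has been parsed into a mapping. The sample entries and the `jurisdiction_note` name are hypothetical.

```python
VALID_FLAGS = {"standard", "escalate", "never"}


def jurisdiction_note(governing_law: str, footprint: dict[str, str]) -> str:
    """Hypothetical helper: state the governing law and its practice profile flag."""
    flag = footprint.get(governing_law)
    if flag is None:
        return f"Governed by {governing_law}. Not listed in the practice profile."
    if flag not in VALID_FLAGS:
        raise ValueError(f"Unrecognized flag for {governing_law}: {flag}")
    return f"Governed by {governing_law}. Practice profile flag: {flag}."


# Made-up footprint; the real values come from the practice profile.
footprint = {"Delaware": "standard", "France": "escalate"}
note = jurisdiction_note("France", footprint)
```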

### Redline granularity

**Edit at the smallest possible granularity.** A redline is a negotiation artifact, not a rewrite. Wholesale clause replacement signals "we threw out your drafting" — it's aggressive, it forces the counterparty to re-read the whole clause, and it discards the parts of their drafting that were fine. Surgical redlines — strike a word, insert a phrase, restructure a subclause — signal "we have specific asks" and are faster to read, understand, and accept.

Default to the smallest edit that achieves the playbook position:
- Replace a **word** before a phrase. ("twelve (12)" → "twenty-four (24)")
- Replace a **phrase** before a sentence. ("paid by the Buyer" → "paid and payable by the Buyer")
- Restructure a **subclause** before replacing the sentence. (Add "(a)" and "(b)" to split a compound condition.)
- Replace a **sentence** before replacing the clause.
- Only replace a **whole clause** when the counterparty's version is so far from your position that surgical edits would be harder to read than a fresh draft — and when you do, say so in the transmittal: "We've replaced §8.2 rather than marking it up because the changes were extensive. Happy to walk you through the delta."

When in doubt, smaller. A client who receives a surgical redline trusts that you read carefully. A client who receives a wholesale replacement wonders whether you read at all.
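
A word-level diff is one way to check how small a proposed edit really is. The sketch below uses Python's `difflib.SequenceMatcher`; the `redline` name and the markup (strikethrough for deletions, bold for insertions) are assumptions, not a house format.

```python
from difflib import SequenceMatcher


def redline(original: str, revised: str) -> str:
    """Hypothetical helper: mark only the words that change."""
    old, new = original.split(), revised.split()
    parts = []
    matcher = SequenceMatcher(None, old, new, autojunk=False)
    for tag, i1, i2, j1, j2 in matcher.get_opcodes():
        if tag == "equal":
            # Unchanged counterparty wording passes through untouched.
            parts.append(" ".join(old[i1:i2]))
            continue
        if i2 > i1:
            parts.append("~~" + " ".join(old[i1:i2]) + "~~")  # struck text
        if j2 > j1:
            parts.append("**" + " ".join(new[j1:j2]) + "**")  # inserted text
    return " ".join(parts)


print(redline("paid by the Buyer", "paid and payable by the Buyer"))
# paid **and payable** by the Buyer
print(redline("within twelve (12) months", "within twenty-four (24) months"))
# within ~~twelve (12)~~ **twenty-four (24)** months
```

If the marked-up output is harder to read than the revised clause on its own, that is the signal to replace the whole clause and say so in the transmittal.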

### Step 6: Assemble the memo

Prepend the work-product header from `~/.claude/plugins/config/claude-for-legal/ip-legal/CLAUDE.md` → `## Outputs` (it differs by user role — see `## Who's using this`).

This memo and the underlying agreement may be privileged, confidential, or both. The output inherits that status from the source. Distribute only within the privilege circle; mark and store it where privileged materials live; strip the work-product header before any external delivery.

> **No silent supplement.** If a research query to the configured legal research tool returns few or no results for a rule the memo needs (enforceability of a moral rights waiver in a given jurisdiction, scope of an implied license, standard for an IP warranty survival period), report what was found and stop. Do NOT fill the gap from web search or model knowledge without asking. Say: "The search returned [N] results from [tool]. Coverage appears thin for [rule / jurisdiction]. Options: (1) broaden the search query, (2) try a different research tool, (3) search the web — results will be tagged `[web search — verify]` and should be checked against a primary source before relying, or (4) flag as unverified and stop. Which would you like?" A lawyer decides whether to accept lower-confidence sources.
>
> **Source attribution.** Where the memo cites a statute, regulation, case, or treatise, tag the citation: `[Westlaw]`, `[statute / regulator site]`, or the MCP tool name for citations retrieved from a legal research connector; `[web search — verify]` for web-search citations; `[model knowledge — verify]` for citations recalled from training data; `[user provided]` for citations from the counterparty draft or house files. Citations tagged `verify` carry higher fabrication risk and should be checked first. Never strip or collapse the tags.

```markdown
[WORK-PRODUCT HEADER — per plugin config ## Outputs]

# IP Clause Review: [Counterparty] [Agreement Type]

**Reviewed:** [date]
**Our side for IP:** [Granting / Receiving / Both]
**Governing law:** [jurisdiction]

---

## Bottom line

[Two sentences. Can the IP allocation stand? What has to change first?]

**Issues:** [N]🔴 [N]🟠 [N]🟡 [N]🟢

**Approval needed from:** [name, per practice profile]

---

## Assignment gap check

[✅ Clear | ⚠️ Gap present — see above]

---

## Clauses by severity

[All clause blocks from Step 3, grouped Critical → Low]

---

## Cross-clause consistency

[Flags from Step 4]

---

## Jurisdiction note

[Flags from Step 5]

---

## Approval routing

[From practice profile — who approves, what triggers automatic escalation]
```
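
The source attribution rule for this memo can be sketched as a lookup that refuses to emit an untagged citation. The tag strings come from the rule itself; the source keys, the `mcp:` prefix for connector names, and the function names are hypothetical.

```python
# Hypothetical source keys mapped to the required tags (\u2014 is the dash in the tag text).
TAGS = {
    "westlaw": "[Westlaw]",
    "regulator": "[statute / regulator site]",
    "web": "[web search \u2014 verify]",
    "model": "[model knowledge \u2014 verify]",
    "user": "[user provided]",
}


def tag_citation(citation: str, source: str) -> str:
    """Hypothetical helper: append the tag that matches where the citation came from."""
    if source.startswith("mcp:"):
        # Assumption: connector results are passed as "mcp:<tool name>".
        return f"{citation} [{source[len('mcp:'):]}]"
    if source not in TAGS:
        # An unknown source is an error, never an untagged citation.
        raise ValueError(f"Unknown citation source: {source}")
    return f"{citation} {TAGS[source]}"


def verify_first(tagged: list[str]) -> list[str]:
    """Order citations so those tagged `verify` are checked first."""
    return sorted(tagged, key=lambda citation: not citation.endswith("verify]"))


queue = verify_first([
    tag_citation("17 U.S.C. § 101", "regulator"),
    tag_citation("Thaler v. Perlmutter", "model"),
])
```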

## Decision posture

When a clause could be read to allocate IP either way, or when it is unclear whether the drafter's chosen words achieve the stated intent, **flag it for attorney review and surface the factors cutting both ways**. Do not silently decide a subjective allocation question. An unresolved IP allocation that gets signed is a one-way door — the error surfaces in diligence, financing, or litigation. Flagging an ambiguous clause that turns out to be fine is a two-way door.

## Quality checks before delivering

- [ ] Practice profile was loaded and the jurisdiction note reflects what's there
- [ ] Assignment gap checked first (for employment/consulting/SOW/WFH)
- [ ] Every 🔴 and 🟠 issue has specific replacement language
- [ ] Cross-clause consistency checked, not just clause-by-clause
- [ ] Source tags applied to citations; no stripped `verify` tags
- [ ] Approver named per practice profile, not "escalate to legal"
- [ ] Output marked with the work-product header
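
Several of these checks are mechanical and can be sketched as a pre-delivery lint. This assumes findings are simple dictionaries with `section`, `severity`, and `redline` keys; those keys, the `delivery_problems` name, and the sample values are hypothetical.

```python
# Headings taken from the memo template.
REQUIRED_SECTIONS = (
    "## Assignment gap check",
    "## Cross-clause consistency",
    "## Jurisdiction note",
)


def delivery_problems(memo: str, header: str, findings: list[dict[str, str]], approver: str) -> list[str]:
    """Hypothetical helper: an empty list means the mechanical checks passed."""
    problems = []
    if not memo.startswith(header):
        problems.append("work-product header missing")
    for section in REQUIRED_SECTIONS:
        if section not in memo:
            problems.append(f"section missing: {section}")
    for finding in findings:
        # Critical and High issues must carry specific replacement language.
        needs_redline = finding["severity"] in ("Critical", "High")
        if needs_redline and not finding.get("redline", "").strip():
            problems.append(f"no redline for section {finding['section']}")
    if approver.strip().lower() in ("", "escalate to legal"):
        problems.append("approver not named")
    return problems


# Made-up draft with one unredlined High issue and a generic approver.
draft = "HEADER\n" + "\n".join(REQUIRED_SECTIONS)
problems = delivery_problems(draft, "HEADER", [{"section": "9.1", "severity": "High"}], "escalate to legal")
```

A heading being present does not show the analysis under it was done, so the judgment items on the list still need a read-through.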

## Close with the next-steps decision tree

End with the next-steps decision tree per CLAUDE.md `## Outputs`. Customize the options to what this skill just produced — the five default branches (draft the X, escalate, get more facts, watch and wait, something else) are a starting point, not a lock-in. The tree is the output; the lawyer picks.

