---
name: matter-workspace
description: >
  Manage matter workspaces — create, list, switch, close, or detach the
  active matter. Use in multi-client private practice to keep one client's
  context separate from another, or when a substantive skill needs to know
  which matter it's working in.
argument-hint: "<new | list | switch | close | none> [slug]"
---

# /matter-workspace

Practitioners work across multiple clients and matters. A matter workspace keeps one client or engagement's context separate from every other. This skill manages those workspaces.

## Subcommands

- `/ip-legal:matter-workspace new <slug>` — create a new matter workspace, run a short intake, write `matter.md`
- `/ip-legal:matter-workspace list` — list matters with status and active flag
- `/ip-legal:matter-workspace switch <slug>` — set the active matter
- `/ip-legal:matter-workspace close <slug>` — archive a matter (move to `~/.claude/plugins/config/claude-for-legal/ip-legal/matters/_archived/`, never delete)
- `/ip-legal:matter-workspace none` — detach from any active matter, work at practice-level only

## Instructions

1. Read `~/.claude/plugins/config/claude-for-legal/ip-legal/CLAUDE.md` — confirm the `## Matter workspaces` section is populated. If `Enabled` is `✗`, tell the user: "Matter workspaces are off — you're configured as an in-house practice with one client, so the plugin works from practice-level context automatically. If you actually work across multiple clients, re-run `/ip-legal:cold-start-interview --redo` and select a private-practice setting. Otherwise, you don't need `/ip-legal:matter-workspace` at all." Don't error — the disabled state is the expected one for in-house users.
2. Follow the subcommand logic below.
3. Dispatch on the first token of `$ARGUMENTS`:
   - `new` → run the intake interview, write `~/.claude/plugins/config/claude-for-legal/ip-legal/matters/<slug>/matter.md`, seed `history.md` and `notes.md`.
   - `list` → enumerate `~/.claude/plugins/config/claude-for-legal/ip-legal/matters/*/matter.md`, print a table, mark the active matter.
   - `switch` → update the `Active matter:` line in the practice-level CLAUDE.md.
   - `close` → move `~/.claude/plugins/config/claude-for-legal/ip-legal/matters/<slug>/` to `~/.claude/plugins/config/claude-for-legal/ip-legal/matters/_archived/<slug>/`, log the close date in `history.md`.
   - `none` → set `Active matter:` to `none — practice-level context only`.
4. Show the user what changed and confirm before writing.
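The enabled check and the dispatch can be sketched as a pure routing function. This is a minimal illustration, not plugin code: `route`, `NEEDS_SLUG`, and the action names `explain-disabled`, `show-usage`, and `ask-for-slug` are hypothetical, and it assumes the `Enabled` value has already been read into a boolean.

```python
from typing import Optional, Tuple

# Hypothetical table: True means the subcommand takes a <slug> argument.
NEEDS_SLUG = {"new": True, "list": False, "switch": True, "close": True, "none": False}


def route(arguments: str, enabled: bool) -> Tuple[str, Optional[str]]:
    """Hypothetical helper: return (action, slug) without touching any files."""
    if not enabled:
        # Disabled is the expected in-house state, so it is reported, not raised.
        return ("explain-disabled", None)
    tokens = arguments.split()
    if not tokens or tokens[0] not in NEEDS_SLUG:
        # Assumption: empty or unknown input falls back to a usage message.
        return ("show-usage", None)
    command = tokens[0]
    if not NEEDS_SLUG[command]:
        return (command, None)
    if len(tokens) < 2:
        # Assumption: a missing slug is asked for rather than guessed.
        return ("ask-for-slug", None)
    return (command, tokens[1])


print(route("switch zenith-dmca", enabled=True))  # ('switch', 'zenith-dmca')
```

Because routing writes nothing, there is still room to show the user the pending change and get confirmation.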

## Notes

- The skill never reads across matters unless `Cross-matter context` is `on` in the practice-level CLAUDE.md.
- Archiving is not deletion — closed matters remain readable for retention/conflicts purposes.
- Slugs are lowercase with hyphens. If a slug is reused across archived and active, the archived one is preserved under `_archived/<slug>/`.

---

Multi-client practitioners (private practice: solo, small firm, large firm) work across many matters, and context from one must not leak into another. This skill is the thin file-management layer that keeps them apart.

**Default state is off.** In-house users don't need this skill; they work at practice level only. Matter workspaces are turned on at cold-start for private-practice users, or by editing `## Matter workspaces` in the practice-level CLAUDE.md. If `Enabled` is `✗`, this skill runs no subcommand; instead it explains the disabled state and suggests `/ip-legal:cold-start-interview --redo` for users who actually need matter isolation.

## Storage layout

All matter data lives under:

```
~/.claude/plugins/config/claude-for-legal/ip-legal/
├── CLAUDE.md                       # practice-level practice profile
└── matters/
    ├── <slug>/
    │   ├── matter.md               # client, counterparty, matter type, key facts, overrides
    │   ├── history.md              # dated log of events, decisions, drafts, reviews
    │   ├── notes.md                # free-form working notes
    │   └── outputs/                # skill outputs for this matter (optional subfolder)
    └── _archived/
        └── <slug>/                 # closed matters — readable but not active
```

Slugs are lowercase with hyphens. Examples: `acme-trademark-2026`, `zenith-dmca`, `novacorp-fto`.
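One way to pin down the slug rule and map a slug onto this layout is sketched here. The regex is an assumption inferred from the examples (digits allowed, no leading, trailing, or doubled hyphens), and `matter_dir` is a hypothetical helper.

```python
import re
from pathlib import Path

# Assumption: lowercase letters and digits, in groups joined by single hyphens.
SLUG_RE = re.compile(r"[a-z0-9]+(?:-[a-z0-9]+)*")


def matter_dir(root: Path, slug: str, archived: bool = False) -> Path:
    """Hypothetical helper: folder for a matter under the plugin config root."""
    if not SLUG_RE.fullmatch(slug):
        raise ValueError(f"invalid slug: {slug!r}")
    matters = root / "matters"
    return matters / "_archived" / slug if archived else matters / slug
```

A pattern this strict also rejects `_archived` and anything containing `/` or `..`, so a slug cannot point at the archive folder or outside `matters/`.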

## Active matter is in the practice CLAUDE.md

The `Active matter:` line under `## Matter workspaces` in the practice-level CLAUDE.md is the single source of truth. Switching a matter edits that line. No separate state file.
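A minimal sketch of reading that line, assuming it appears as plain text starting with `Active matter:` (no bold or bullet markup). `read_active_matter` and `DETACHED` are hypothetical names.

```python
from typing import Optional

# The detached value used by the `none` subcommand (\u2014 is the dash in that string).
DETACHED = "none \u2014 practice-level context only"


def read_active_matter(claude_md: str) -> Optional[str]:
    """Hypothetical helper: return the active slug, or None when detached."""
    in_section = False
    for line in claude_md.splitlines():
        if line.startswith("## "):
            # Only lines under `## Matter workspaces` count.
            in_section = line.strip() == "## Matter workspaces"
        elif in_section and line.startswith("Active matter:"):
            # Assumption: the line is unformatted plain text.
            value = line.split(":", 1)[1].strip()
            return None if value == DETACHED else value
    raise LookupError("no 'Active matter:' line under '## Matter workspaces'")
```

Comparing against the full detached string, rather than a `none` prefix, keeps a slug that happens to start with "none" from being misread as detached.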

## Subcommand logic

### `new <slug>`

1. Confirm that neither `matters/<slug>/` nor `matters/_archived/<slug>/` already exists. If either does, ask the user to pick a different slug.
2. Run the intake interview:
   - **Client** (the party we represent, or the internal business unit if in-house)
   - **Counterparty** (the other side; may be multiple parties, or "unknown third-party infringer" for watch-triggered matters)
   - **Matter type** (read the plugin's practice profile for typical categories; for ip-legal: trademark clearance | trademark enforcement | DMCA | patent FTO | patent infringement | IP clause review | OSS compliance | portfolio maintenance | other)
   - **Confidentiality level** (standard | heightened | clean-team; `heightened` calls for extra care when cross-matter context is on, and `clean-team` is common in patent FTO work)
   - **Key facts** (2–5 sentences: what this matter is about, who the stakeholders are, what's at stake)
   - **Matter-specific overrides to the practice posture** (e.g., "client wants aggressive posture for this mark only", "counterparty is a strategic partner — measured tone only", "inventor unavailable — don't surface for interview")
   - **Related matters** (slugs of any connected matters)
3. Write `matters/<slug>/matter.md` using the template below.
4. Seed `matters/<slug>/history.md` with a single "Opened" entry.
5. Create an empty `matters/<slug>/notes.md`.
6. Do **not** auto-switch to the new matter. Ask: "Want to switch to `<slug>` now? (`/ip-legal:matter-workspace switch <slug>`)"
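The file-writing part of these steps can be sketched as follows. It assumes the slug is already valid, the intake answers have been rendered into `matter_md`, and the user has confirmed the write; `create_matter` and its parameters are hypothetical.

```python
from datetime import date
from pathlib import Path


def create_matter(root: Path, slug: str, matter_md: str, title: str, opened: date) -> Path:
    """Hypothetical helper: create matters/<slug>/ and its three starter files."""
    matters = root / "matters"
    target = matters / slug
    # Refuse a slug already used by an active or an archived matter.
    if target.exists() or (matters / "_archived" / slug).exists():
        raise FileExistsError(f"slug already in use: {slug}")

    target.mkdir(parents=True)
    # Assumption: matter_md is the filled-in template from the intake interview.
    (target / "matter.md").write_text(matter_md, encoding="utf-8")
    history = (
        f"# History: {title}\n\n"
        "Append-only event log. Most recent at top.\n\n---\n\n"
        f"## {opened.isoformat()} \u2014 Matter opened\n\n"
        f"Intake completed. Slug: `{slug}`. Status: active.\n"
    )
    (target / "history.md").write_text(history, encoding="utf-8")
    (target / "notes.md").touch()  # empty file
    return target
```

The function never opens the practice-level CLAUDE.md, so creating a matter cannot change which one is active.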

### `list`

Enumerate `matters/*/matter.md`. Read each file's front-matter or first few lines to extract status. Print a table:

| Slug | Client | Matter type | Status | Opened | Active |
|---|---|---|---|---|---|

Mark the currently-active matter with `*`. Include `_archived/*` under a separate "Archived" heading if any exist.
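A rough sketch of building that table, assuming each `matter.md` follows this skill's template. All function names are hypothetical.

```python
import re
from pathlib import Path
from typing import Optional

HEADER = "| Slug | Client | Matter type | Status | Opened | Active |\n|---|---|---|---|---|---|"


def field(text: str, name: str) -> str:
    """Hypothetical helper: value of a '**Name:** value' line, or ''."""
    match = re.search(rf"^\*\*{re.escape(name)}:\*\*[ \t]*(.+)$", text, re.MULTILINE)
    return match.group(1).strip() if match else ""


def matter_type(text: str) -> str:
    """Hypothetical helper: first non-blank line after '## Matter type', or ''."""
    match = re.search(r"^## Matter type\n+(.+)$", text, re.MULTILINE)
    return match.group(1).strip() if match else ""


def render_table(folder: Path, active: Optional[str]) -> str:
    """Hypothetical helper: one row per <folder>/<slug>/matter.md."""
    rows = [HEADER]
    for path in sorted(folder.glob("*/matter.md")):  # one level deep only
        text = path.read_text(encoding="utf-8")
        slug = path.parent.name
        cells = [
            slug,
            field(text, "Client"),
            matter_type(text),
            field(text, "Status"),
            field(text, "Opened"),
            "*" if slug == active else "",
        ]
        rows.append("| " + " | ".join(cells) + " |")
    return "\n".join(rows)


def render_list(root: Path, active: Optional[str]) -> str:
    """Hypothetical helper: main table, plus an Archived table if any exist."""
    matters = root / "matters"
    output = render_table(matters, active)
    archived = matters / "_archived"
    if archived.is_dir() and any(archived.glob("*/matter.md")):
        output += "\n\n### Archived\n\n" + render_table(archived, None)
    return output
```

The one-level glob skips archived matters on its own, since their files sit at `matters/_archived/<slug>/matter.md`.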

### `switch <slug>`

1. Confirm `matters/<slug>/matter.md` exists. If not, offer `/ip-legal:matter-workspace new <slug>`.
2. Edit the `Active matter:` line in the practice-level CLAUDE.md to `Active matter: <slug>`.
3. Show the user the `matter.md` summary so they can confirm they're on the right matter.
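A minimal sketch of the switch, assuming a valid slug and a user who has already approved the write. `switch_matter` is a hypothetical name.

```python
import re
from pathlib import Path


def switch_matter(root: Path, slug: str) -> str:
    """Hypothetical helper: set the active matter and return its matter.md text."""
    matter_md = root / "matters" / slug / "matter.md"
    if not matter_md.is_file():
        raise FileNotFoundError(f"no such matter: {slug} (offer `new {slug}`)")

    profile = root / "CLAUDE.md"
    # CLAUDE.md writes the label in bold: '**Active matter:** none'.
    updated, count = re.subn(
        r"^\*\*Active matter:\*\*.*$",
        lambda _match: f"**Active matter:** {slug}",
        profile.read_text(encoding="utf-8"),
        count=1,
        flags=re.MULTILINE,
    )
    if count == 0:
        raise LookupError("no 'Active matter:' line in CLAUDE.md")
    profile.write_text(updated, encoding="utf-8")
    return matter_md.read_text(encoding="utf-8")
```

An archived matter fails the existence check because it is no longer at `matters/<slug>/`, so it cannot become active by accident.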

### `close <slug>`

1. Confirm `matters/<slug>/` exists.
2. Add a "Closed" entry with today's date above the existing entries in `matters/<slug>/history.md` (the log is most recent first).
3. Move `matters/<slug>/` → `matters/_archived/<slug>/`.
4. If the closed matter was the active matter, set `Active matter:` to `none — practice-level context only`.
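These steps might look like the following sketch. `close_matter` is hypothetical. It assumes the seed layout of `history.md`, where entries start after the first `---` rule; the new entry goes at the top because the seed says "Most recent at top". It refuses to overwrite an existing archive folder, because an archived matter is preserved under `_archived/<slug>/`.

```python
import re
from datetime import date
from pathlib import Path

DETACHED = "none \u2014 practice-level context only"


def close_matter(root: Path, slug: str, closed: date) -> Path:
    """Hypothetical helper: log the close, archive the folder, detach if active."""
    source = root / "matters" / slug
    dest = root / "matters" / "_archived" / slug
    if not source.is_dir():
        raise FileNotFoundError(f"no such matter: {slug}")
    if dest.exists():
        # The archived matter is preserved, so it is not overwritten.
        raise FileExistsError(f"already archived: {slug}")

    history = source / "history.md"
    # Insert just after the first '---' rule; with no rule, the entry lands at the end.
    head, rule, entries = history.read_text(encoding="utf-8").partition("\n---\n")
    entry = f"\n## {closed.isoformat()} \u2014 Closed\n"
    history.write_text(head + rule + entry + entries, encoding="utf-8")

    dest.parent.mkdir(exist_ok=True)
    source.rename(dest)  # a move, not a delete

    profile = root / "CLAUDE.md"
    # Matches only when this exact slug is the active matter.
    updated = re.sub(
        rf"^\*\*Active matter:\*\* {re.escape(slug)}[ \t]*$",
        f"**Active matter:** {DETACHED}",
        profile.read_text(encoding="utf-8"),
        flags=re.MULTILINE,
    )
    profile.write_text(updated, encoding="utf-8")
    return dest
```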

### `none`

Set `Active matter:` in the practice-level CLAUDE.md to `none — practice-level context only`. Confirm with the user before writing.
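One possible way to support that confirmation is to compute the edit in memory and show it as a diff. Using a unified diff is an assumption, and `preview_detach` is a hypothetical name.

```python
import difflib
import re
from typing import List, Tuple

DETACHED = "none \u2014 practice-level context only"


def preview_detach(claude_md: str) -> Tuple[str, List[str]]:
    """Hypothetical helper: return (new text, diff lines); writes nothing."""
    # CLAUDE.md writes the label in bold: '**Active matter:** none'.
    updated = re.sub(
        r"^\*\*Active matter:\*\*.*$",
        f"**Active matter:** {DETACHED}",
        claude_md,
        count=1,
        flags=re.MULTILINE,
    )
    diff = difflib.unified_diff(
        claude_md.splitlines(),
        updated.splitlines(),
        fromfile="before",
        tofile="after",
        lineterm="",
        n=0,  # changed lines only, no surrounding context
    )
    return updated, list(diff)
```

An empty diff means nothing would change (already detached, or no such line), so there is nothing to write.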

## `matter.md` template

```markdown
[WORK-PRODUCT HEADER — per plugin config ## Outputs — differs by role; see `## Who's using this` in the practice-level CLAUDE.md]

# Matter: [Client] — [short description]

**Slug:** [slug]
**Opened:** [YYYY-MM-DD]
**Status:** active
**Confidentiality:** [standard / heightened / clean-team]

---

## Parties

**Client:** [name]
**Counterparty:** [name(s)]

## Matter type

[trademark clearance | trademark enforcement | DMCA | patent FTO | patent infringement | IP clause review | OSS compliance | portfolio maintenance | other — with one-line rationale]

## Key facts

[2–5 sentences. What this matter is about. Who the stakeholders are. What's at stake. What makes it different from the default posture.]

## Matter-specific overrides

*Any deviation from the practice-level posture that applies to this matter and only this matter.*

- [e.g., "Enforcement posture: measured here even though house default is aggressive — counterparty is a key channel partner."]
- [e.g., "Approval for assertion: extra sign-off from marketing required before any letter goes out."]
- [e.g., "Clean-team: matter files not readable even with cross-matter context on."]

## Related matters

- [slug — one line why related]

## Notes on confidentiality

[If heightened or clean-team, describe why. Who may see matter files. Whether cross-matter context is permissible even if globally on.]
```

## `history.md` seed

```markdown
# History: [Client] — [short description]

Append-only event log. Most recent at top.

---

## [YYYY-MM-DD] — Matter opened

Intake completed. Slug: `[slug]`. Status: active.
[Any initial context worth preserving beyond matter.md — e.g., "Opened in response to watch-service hit on `APEXLEAF` in class 25."]
```

## Cross-matter context

The practice-level CLAUDE.md has a `Cross-matter context:` flag. When it's `off` (the default), a skill working in matter A **never reads** files in `matters/B/` for any other `B`. Period. This is the confidentiality guarantee the setting exists to provide.

When it's `on`, a skill still loads only the active matter by default. It may read files across matter folders only when the user explicitly asks it to (e.g., "show me every enforcement letter we've sent on this mark across matters"), and not from a matter whose own `matter.md` bars cross-matter access (as in the template's clean-team override).
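Taken together, these rules amount to a small gate, sketched here with hypothetical names. `target_opts_out` is an assumed boolean standing in for a per-matter restriction such as the template's clean-team override; how it is read from `matter.md` is left open.

```python
from typing import Optional


def may_read(
    target: str,
    active: Optional[str],
    cross_matter_on: bool,
    user_asked: bool,
    target_opts_out: bool,
) -> bool:
    """Hypothetical helper: may a skill read files in matters/<target>/?"""
    if target == active:
        return True  # the active matter is always readable
    if not cross_matter_on:
        return False  # flag off: never read another matter
    if not user_asked:
        return False  # flag on is not enough without an explicit request
    # Assumption: a matter-level restriction wins over the global flag.
    return not target_opts_out
```

Reading another matter requires every condition to hold, so any single "no" denies access.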

## What this skill does not do

- **Run a conflicts check.** Conflicts are the practitioner's/firm's job; the intake captures what the user declares.
- **Enforce retention.** Closing archives a matter; it does not delete. Retention policy is out of scope.
- **Auto-route outputs.** The substantive skill decides where to write; this skill tells it *which folder* is active, not what to put in it.
- **Decide whether cross-matter access is appropriate.** It reads the flag and obeys.
