---
name: oss-review
description: >
  Open source license compliance check for a dependency list, a single
  library, or outbound code. Use when reviewing a manifest, SBOM, or repo for
  copyleft obligations and license compatibility, when asked whether a library
  can ship, or when preparing code to be open-sourced.
argument-hint: "[file path to manifest / SBOM | package name | repo path | paste text]"
---

# /oss-review

Runs an open source license compliance check against the practice profile in `~/.claude/plugins/config/claude-for-legal/ip-legal/CLAUDE.md`. Classifies dependencies by license family, maps obligations to the deployment model, flags license-unknown and non-OSI-posing-as-OSS packages, and recommends actions — comply, replace, remove, seek legal review, seek commercial license.

## Instructions

1. **Load `~/.claude/plugins/config/claude-for-legal/ip-legal/CLAUDE.md`.** If it is missing or still contains placeholders, stop and prompt: "Run `/ip-legal:cold-start-interview` first. I need to learn your practice profile (and OSS policy, if any) before I can review." If the practice profile points at an uploaded OSS policy, read that too: it is the source of truth for accepted / review / banned licenses on this team.

2. **Establish the scope:** a dependency list (package.json, requirements.txt, go.mod, Gemfile, Cargo.toml, pom.xml, SBOM), a single library, or outbound code the team is preparing to open-source. If the user passed a path, infer from the file; otherwise ask.

3. **Establish the deployment model** (SaaS, distributed binary, internal only, or embedded) before classifying obligations. The same dependency list triggers different obligations under each model.

4. **Follow the workflow below.** In particular:
   - Read the actual license text, not just metadata: LICENSE files can be wrong and package metadata can be stale.
   - Classify each package into permissive / weak copyleft / strong copyleft / public domain / non-OSI / unknown.
   - Flag license-unknown as "needs review," not permissive by default.
   - Flag non-OSI source-available licenses (SSPL, BUSL, Commons Clause, Elastic License, fair-source) — these are not open source.
   - For outbound code, check that the chosen outbound license is compatible with every embedded dependency.

5. **Output the memo** per the template below — work-product header first, bottom line, top-of-memo flags, per-package blocks grouped by severity, jurisdiction note, outbound check (if applicable), approval routing.

6. **Respect the decision posture.** When a copyleft-trigger analysis turns on a contested question (AGPL's "interacts over a network," GPL-3.0's "conveying," LGPL linking scope), flag for attorney review and surface the factors cutting both ways. Anything flagged as strong copyleft or license-unknown goes to an attorney before the dependency ships or the code is released.

## Examples

```
/ip-legal:oss-review ~/code/my-project/package.json
/ip-legal:oss-review ~/code/my-project/requirements.txt
/ip-legal:oss-review redis
/ip-legal:oss-review ~/code/my-project  # repo root — scan all manifests
```

---

## Works better connected

OSS clearance requests usually come in via a ticketing system. Connected to
Jira, Linear, or Asana, this skill can: monitor incoming OSS requests, respond
with guidance directly in the ticket (flagging incomplete info, asking for the
repo link, returning the license-family classification), and track clearance
status across requests.

Without a connector, paste the ticket or describe the request and I'll handle
it one at a time. See `CONNECTORS.md` at the repo root for how to add a
ticketing connector.

## Matter context

**Matter context.** Check `## Matter workspaces` in the practice-level CLAUDE.md. If `Enabled` is `✗` (the default for in-house users), skip the rest of this paragraph — skills use practice-level context and the matter machinery is invisible. If enabled and there is no active matter, ask: "Which matter is this for? Run `/ip-legal:matter-workspace switch <slug>` or say `practice-level`." Load the active matter's `matter.md` for matter-specific context and overrides. Write outputs to the matter folder at `~/.claude/plugins/config/claude-for-legal/ip-legal/matters/<matter-slug>/`. Never read another matter's files unless `Cross-matter context` is `on`.

---

## Purpose

Tell the user what licenses are in their dependency tree, what obligations those licenses trigger given how the code will be deployed, and what to do about each one. The output is a memo the lawyer (or the engineer with attorney access) can act on — comply, replace, remove, seek legal review, seek commercial license.

**This is a first-pass classification.** Copyleft analysis depends on the deployment model, the degree of linking, the jurisdiction, and sometimes on legal questions that have not been tested in court (notably AGPL's "interacts over a network," GPL-3.0's patent clause). For anything that classifies as strong copyleft or license-unknown, an attorney evaluates before the dependency ships or the code is released. The skill reports what it found; the lawyer decides what to do.

## Precondition: load the practice profile

**Before scanning dependencies, read `~/.claude/plugins/config/claude-for-legal/ip-legal/CLAUDE.md`.** If it is missing or still contains placeholders, stop and run `/ip-legal:cold-start-interview`. The practice profile tells you:

- Who owns OSS review on this team (often engineering with legal sign-off)
- Escalation routing for copyleft obligations
- The work-product header to prepend

If the practice profile has an OSS policy uploaded, read that too — it is the source of truth for which licenses the team accepts, which trigger review, and which are banned.

## Workflow

### Step 1: What's the scope?

Ask (or infer from what the user provided):

> What are we reviewing?
>
> 1. **A dependency list** — `package.json`, `requirements.txt`, `go.mod`, `Gemfile`, `Cargo.toml`, `pom.xml`, an SBOM (SPDX / CycloneDX), a lockfile
> 2. **A single library** — one specific package you're considering adding
> 3. **Our own code** — we're planning to open-source this and need to check what's embedded

The analysis path differs:

- Dependency list → classify every entry, roll up obligations
- Single library → classify one package and walk its transitive dependencies if available
- Outbound code → check what's embedded (direct and transitive), check whether the chosen outbound license is compatible with all embedded licenses, check that the LICENSE / NOTICE files are correct
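
A minimal sketch of the "infer, otherwise ask" rule for a path or package-name argument. The manifest names come from the list above; the `infer_scope` helper, the lockfile names, and the SBOM suffixes are illustrative assumptions, not an exhaustive set.

```python
from pathlib import Path

# Manifest names listed in Step 1.
MANIFESTS = {"package.json", "requirements.txt", "go.mod",
             "Gemfile", "Cargo.toml", "pom.xml"}
# Assumption: common lockfile names and SBOM suffixes, not exhaustive.
LOCKFILES = {"package-lock.json", "yarn.lock", "Gemfile.lock",
             "Cargo.lock", "poetry.lock"}
SBOM_SUFFIXES = (".spdx", ".spdx.json", ".cdx.json", ".cdx.xml")


def infer_scope(arg: str) -> str:
    """Hypothetical helper: guess the review scope, or return "ask"."""
    path = Path(arg).expanduser()
    name = path.name
    if name in MANIFESTS or name in LOCKFILES or name.endswith(SBOM_SUFFIXES):
        return "dependency list"
    if path.is_dir():
        # Repo root: scan all manifests.
        return "dependency list"
    if "/" not in arg and not path.exists():
        # A bare name that is not a file on disk reads as a package name.
        return "single library"
    return "ask"
```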

### Step 2: What's the deployment model?

This is the single most important input after the license list — the same library carries different obligations depending on how the software is delivered. Ask:

> How will this be deployed?
>
> 1. **SaaS / hosted service** — users access over a network; nothing ships to the user
> 2. **Distributed binary** — we ship compiled code to users (desktop app, mobile app, on-prem server, CLI tool)
> 3. **Internal only** — used only inside the company, not distributed outside
> 4. **Embedded / firmware** — shipped in hardware or as closed-system firmware

| Deployment | Licenses that materially matter |
|---|---|
| SaaS | AGPL (network-trigger), permissive attribution in any UI, SSPL/BUSL/Elastic if repurposing as competing service |
| Distributed binary | GPL, LGPL, MPL, EPL (all trigger on distribution), permissive attribution |
| Internal only | Most copyleft does not trigger — no distribution. Permissive attribution still good hygiene. AGPL still triggers if users outside the company interact over the network. |
| Embedded / firmware | GPL is especially hard to comply with here (source disclosure + reproducible build + installation information in some cases). Plan for this before shipping, not after. |

Flag the deployment model in the output memo — the same dependency list reviewed against "SaaS" vs. "distributed binary" yields different obligations.
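
One way to express the copyleft rows of the table, as a rough sketch. The `copyleft_trigger` helper, its parameters, and its return strings are hypothetical, and it assumes that SaaS and internal deployments deliver no covered code to third parties.

```python
DISTRIBUTION_COPYLEFT = {"GPL", "LGPL", "MPL", "EPL"}
DISTRIBUTED = {"binary", "embedded"}
# Assumption: these models deliver no covered code to third parties.
NOT_DISTRIBUTED = {"saas", "internal"}


def copyleft_trigger(family: str, deployment: str,
                     outside_network_users: bool = False) -> str:
    """Hypothetical helper: first-pass read of whether copyleft triggers."""
    if deployment not in DISTRIBUTED | NOT_DISTRIBUTED:
        raise ValueError("establish the deployment model first")
    if family not in DISTRIBUTION_COPYLEFT | {"AGPL"}:
        return "needs review"  # family not covered by this sketch
    if deployment in DISTRIBUTED:
        return "triggered by distribution"
    if family == "AGPL" and (deployment == "saas" or outside_network_users):
        # Contested question: route to an attorney rather than decide here.
        return "network clause: attorney review"
    return "likely not triggered"
```

For example, `copyleft_trigger("GPL", "binary")` returns `"triggered by distribution"`, while `copyleft_trigger("GPL", "saas")` returns `"likely not triggered"`.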

### Step 3: Classify each dependency

For every package, determine the license. Read the actual license text, not just the metadata — LICENSE files can be wrong (the file says MIT but the headers say GPL; the README claims Apache but there's no license file), and package manager metadata can be stale.

Classify into:

| Bucket | Examples | Key obligations |
|---|---|---|
| **Permissive** | MIT, BSD-2-Clause, BSD-3-Clause, Apache-2.0, ISC, Zlib, Unlicense | Attribution, preserve license text, Apache-2.0 adds patent grant + NOTICE requirement |
| **Weak copyleft** | LGPL-2.1, LGPL-3.0, MPL-2.0, EPL-1.0, EPL-2.0, CDDL | File-level or library-level source disclosure; linking rules vary |
| **Strong copyleft** | GPL-2.0, GPL-3.0, AGPL-3.0, OSL, EUPL (depending on version) | Broad source disclosure; AGPL extends to network use |
| **Public domain / dedication** | CC0, Unlicense, WTFPL | Typically no obligations, but some are contested in jurisdictions that don't recognize dedication to public domain |
| **Non-OSI source-available** | SSPL, BUSL, Commons Clause, Elastic License, Confluent Community, fair-source family | Not open source — restrict commercial use, competing-service use, or both. Read the specific license. |
| **Other / custom / unknown** | vendor-specific, proprietary, missing license file, license conflict between file and headers | Stop — do not treat as permissive by default |
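
A minimal sketch of the bucket lookup, assuming the license text has already been read and reduced to a single SPDX identifier. The `classify` helper is hypothetical, the version suffixes for licenses the table names without one (e.g., `CDDL-1.0`, `SSPL-1.0`) are assumptions, and Unlicense is placed under public domain. The point is the default: anything not matched is unknown.

```python
from typing import Optional

# Assumption: SPDX identifiers chosen to match the table's examples.
BUCKETS = {
    "permissive": {"MIT", "BSD-2-Clause", "BSD-3-Clause",
                   "Apache-2.0", "ISC", "Zlib"},
    "weak copyleft": {"LGPL-2.1", "LGPL-3.0", "MPL-2.0", "EPL-1.0",
                      "EPL-2.0", "CDDL-1.0", "CDDL-1.1"},
    "strong copyleft": {"GPL-2.0", "GPL-3.0", "AGPL-3.0",
                        "OSL-3.0", "EUPL-1.2"},
    "public domain": {"CC0-1.0", "Unlicense", "WTFPL"},
    "non-OSI": {"SSPL-1.0", "BUSL-1.1", "Elastic-2.0"},
}


def classify(spdx_id: Optional[str]) -> str:
    """Hypothetical helper: map one SPDX identifier to a bucket."""
    if not spdx_id:
        return "unknown"  # missing license file
    # GNU identifiers carry -only / -or-later; the bucket is the same for both.
    base = spdx_id.strip()
    for suffix in ("-only", "-or-later"):
        if base.endswith(suffix):
            base = base[: -len(suffix)]
    for bucket, ids in BUCKETS.items():
        if base in ids:
            return bucket
    return "unknown"  # never permissive by default
```

A compound expression such as `MIT OR GPL-2.0-only` also lands in `unknown`, which forces someone to record which license the team is electing.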

Flag:

- **Dual-licensed packages** — which license are we using? The choice may change obligations.
- **Deprecated packages** — the package is no longer maintained; is there a supported replacement?
- **Packages with a copyleft dependency in their own tree** — the top-level license is permissive but a transitive dependency is copyleft.
- **Packages that changed license recently** — Redis, MongoDB, Elastic, HashiCorp — make sure the version pinned is under the license you think it is.
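
The transitive-copyleft flag can be sketched as a breadth-first walk of the dependency graph that records how each flagged package is reached. The `flagged_paths` helper, the input shapes, the prefix list, and the package names are all hypothetical; it assumes the graph has already been resolved from a lockfile or SBOM.

```python
from collections import deque

# Assumption: identifier prefixes for the weak and strong copyleft buckets.
COPYLEFT_PREFIXES = ("GPL-", "LGPL-", "AGPL-", "MPL-", "EPL-",
                     "CDDL-", "OSL-", "EUPL-")


def flagged_paths(root, deps, licenses):
    """Return (path, license) for each copyleft or unknown package reachable from root."""
    found = []
    seen = {root}  # guards against cycles and repeated packages
    queue = deque([[root]])
    while queue:
        path = queue.popleft()
        lic = licenses.get(path[-1])
        if lic is None:
            found.append((path, "unknown"))
        elif lic.startswith(COPYLEFT_PREFIXES):
            found.append((path, lic))
        for child in deps.get(path[-1], []):
            if child not in seen:
                seen.add(child)
                queue.append(path + [child])
    return found


# Hypothetical packages: the top level is MIT, the problems sit lower down.
deps = {"lib-a@1.0": ["lib-b@2.1", "lib-c@0.3"], "lib-b@2.1": ["lib-d@4.0"]}
licenses = {"lib-a@1.0": "MIT", "lib-b@2.1": "MIT", "lib-d@4.0": "GPL-3.0-only"}
flags = flagged_paths("lib-a@1.0", deps, licenses)
```

Keying on `name@version` keeps the license tied to the pinned version, and the recorded path shows which direct dependency would need to be replaced.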

### Step 4: Map obligations to the deployment model

For each classified dependency, state what the deployment model triggers:

```markdown
### [package@version] — [License]

**Classification:** [Permissive / Weak copyleft / Strong copyleft / Public domain / Non-OSI / Unknown]

**Obligations for our deployment ([SaaS / binary / internal / embedded]):**

- [ ] [Specific obligation — e.g., "Include attribution in a NOTICES file shipped with the app"]
- [ ] [e.g., "If we modify and distribute, publish source of our modifications"]
- [ ] [e.g., "AGPL network trigger — if users access our modified version over a network, source must be offered to them"]

**Risk:** 🔴 Critical | 🟠 High | 🟡 Medium | 🟢 Low

**Recommendation:** [Comply with obligations | Replace with [alternative] | Remove | Attorney review before shipping | Seek commercial license from [vendor]]
```

> **How is the copyleft dependency consumed?** The linking relationship determines whether copyleft actually triggers. Ask or determine:
> - **Static linking / compilation together:** The works are combined into one binary. Strong signal that copyleft triggers (LGPL "work based on the Library," GPL derivative work).
> - **Dynamic linking / shared library:** The works remain separable at runtime. LGPL explicitly permits this ("work that uses the Library"). GPL's position is contested (FSF says derivative, others disagree).
> - **Header inclusion / inline functions:** Can create a derivative work depending on how much is included.
> - **Subprocess / IPC:** Separate processes communicating over well-defined interfaces. Generally not derivative.
> - **Network API call:** For most licenses, no. For **AGPL**, the network-interaction clause means serving the software over a network IS distribution. In a microservices architecture, an AGPL component behind an API still triggers.
> - **File-scope copyleft (MPL):** Only the modified files carry copyleft, not the whole work. Check whether any copyleft files were modified.
>
> **The severity rating depends on this.** "LGPL — weak copyleft, linking rules vary" without the linking analysis is the answer that gets an engineer sued. Static-linked LGPL in a proprietary product is 🔴 Critical. Dynamic-linked LGPL is 🟢 Low. Same license, opposite rating.
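
A rough sketch of how the linking facts move an LGPL rating, assuming a proprietary product. The `lgpl_severity` helper and its parameters are hypothetical.

```python
def lgpl_severity(linking: str, distributed: bool) -> str:
    """Hypothetical helper: first-pass LGPL rating for a proprietary product."""
    if not distributed:
        return "Low"  # LGPL obligations attach on distribution
    if linking == "static":
        return "Critical"
    if linking == "dynamic":
        return "Low"
    if linking == "headers":
        return "needs review"  # depends on how much is included
    return "needs review"  # linking not established or not modeled here
```

If nobody has confirmed how the library is linked, the result is "needs review" rather than a guessed rating.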

**Severity calibration:**

| Level | Means |
|---|---|
| 🔴 Critical | Strong copyleft in a deployment that triggers it (e.g., GPL in a distributed binary, AGPL in a SaaS). Non-OSI license that the business model actually conflicts with (e.g., SSPL while we're building a managed service). License cannot be determined and the package is load-bearing. |
| 🟠 High | Weak copyleft with obligations the team hasn't set up for (file-level disclosure, NOTICE requirements). Dual-licensed where the chosen license is ambiguous. License file says one thing, headers say another. |
| 🟡 Medium | Permissive with attribution requirements that haven't been wired into the build (missing NOTICES file, missing LICENSE in distribution). Transitive copyleft in a position that may or may not trigger, depending on how the library is consumed. |
| 🟢 Low | Permissive with obligations already satisfied. Copyleft in a deployment model that doesn't trigger it (e.g., GPL library used internally only, with no redistribution). |
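
The calibration table can be read as an ordered set of rules in which the most severe match wins. This is a sketch under that reading: the `Finding` fields and the `severity` helper are hypothetical, linking is not modeled, and cases the table does not address return "needs review".

```python
from dataclasses import dataclass
from typing import Optional


@dataclass
class Finding:
    """Hypothetical record of the facts gathered for one package."""
    bucket: str
    triggered: Optional[bool] = None  # None: may or may not trigger
    obligations_met: bool = False
    load_bearing: bool = True
    business_conflict: bool = False
    ambiguous: bool = False  # unclear dual-license choice or file/header conflict
    transitive: bool = False


def severity(f: Finding) -> str:
    """Apply the rules from most to least severe; the first match wins."""
    if f.bucket == "strong copyleft" and f.triggered:
        return "Critical"
    if f.bucket == "non-OSI" and f.business_conflict:
        return "Critical"
    if f.bucket == "unknown":
        # License unknown is "needs review"; Critical when load-bearing.
        return "Critical" if f.load_bearing else "needs review"
    if f.ambiguous:
        return "High"
    if f.bucket.endswith("copyleft"):
        if f.triggered is None:
            # The Medium rule covers transitive copyleft that may or may not trigger.
            return "Medium" if f.transitive else "needs review"
        if not f.triggered:
            return "Low"
        # Only triggered weak copyleft reaches this line.
        # The table does not address the case where its obligations are met.
        return "needs review" if f.obligations_met else "High"
    if f.bucket == "permissive":
        return "Low" if f.obligations_met else "Medium"
    return "needs review"  # not addressed by the table
```

The defaults (`load_bearing=True`, `obligations_met=False`) lean toward over-flagging, so an unanswered question on either point raises the rating instead of lowering it.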

### Step 5: Flag failure modes

Call out any of the following in a top-of-memo section:

- **License unknown** — classify as "needs review," not permissive. An unclassified dependency should stop a ship decision, not slip through.
- **License file conflicts with file headers** — read both and report the conflict.
- **Incompatible combinations** — GPL-2.0 only + Apache-2.0 historically a known incompatibility; check MPL / EPL / GPL combinations carefully.
- **Non-OSI licenses posing as open source** — SSPL, BUSL, Commons Clause, Elastic License, Confluent Community. Read the license; don't rely on GitHub's "open source" badge.
- **License changes** — if a prior version was permissive and the current version is source-available, the pin matters.
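
The file-versus-header conflict can be partly pre-screened. This sketch assumes source files carry `SPDX-License-Identifier:` tags; the `header_conflicts` helper and the sample files are hypothetical. Files without a tag are returned separately, because prose license headers still have to be read.

```python
import re

# Captures the expression after the tag, dropping a trailing "*/" or "-->".
SPDX_TAG = re.compile(
    r"SPDX-License-Identifier:[ \t]*(.+?)[ \t]*(?:\*/|-->)?[ \t]*$",
    re.MULTILINE,
)


def header_conflicts(declared, sources):
    """Compare each file's SPDX tag with the license the LICENSE file declares."""
    conflicts, untagged = {}, []
    for path, text in sources.items():
        match = SPDX_TAG.search(text)  # first tag in the file only
        if match is None:
            untagged.append(path)
        elif match.group(1) != declared:
            conflicts[path] = match.group(1)
    return conflicts, untagged


# Hypothetical repo whose LICENSE file says MIT.
sources = {
    "src/main.c": "/* SPDX-License-Identifier: MIT */\nint main(void);\n",
    "src/parse.c": "// SPDX-License-Identifier: GPL-2.0-only\nint parse(void);\n",
    "src/util.c": "int util(void);\n",
}
conflicts, untagged = header_conflicts("MIT", sources)
```

Here `src/parse.c` is reported as a conflict and `src/util.c` goes on the list to read by hand.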

### Step 6: Outbound check (if reviewing our own code before open-sourcing)

If the user is preparing to open-source code:

- Confirm the chosen outbound license is compatible with every embedded dependency's license (e.g., you cannot release the combined work under MIT if you've embedded GPL code; the combined work must be GPL)
- Confirm the LICENSE file is present and correct
- Confirm the NOTICE file is present and lists required attributions (Apache-2.0 and others)
- Confirm third-party license texts are bundled where required
- Confirm the repo, including its history, contains no proprietary or confidential code, no customer data, and no embedded credentials
- Confirm the trademark and brand policy for any project name (separate from the copyright license)
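
A deliberately narrow sketch of the compatibility check in the first item. The `outbound_check` helper and its result strings are hypothetical, and the list of licenses treated as embeddable anywhere is an assumption; it only decides the clear cases and sends every other pair to review.

```python
# Assumption: short permissive licenses that can generally be embedded
# under another outbound license, provided their notices are kept.
SIMPLE_PERMISSIVE = {"MIT", "BSD-2-Clause", "BSD-3-Clause", "ISC"}


def outbound_check(outbound: str, embedded: str) -> str:
    """Hypothetical helper: first-pass result for one outbound/embedded pair."""
    if embedded == outbound or embedded in SIMPLE_PERMISSIVE:
        return "ok, keep notices"
    permissive_outbound = outbound in SIMPLE_PERMISSIVE | {"Apache-2.0"}
    if permissive_outbound and embedded.startswith(("GPL-", "AGPL-")):
        return "incompatible"  # the combined work cannot be permissive
    if {outbound, embedded} == {"GPL-2.0-only", "Apache-2.0"}:
        return "incompatible"
    return "needs review"


# Hypothetical project to be released under MIT.
embedded = {"lib-a": "ISC", "lib-b": "GPL-3.0-only", "lib-c": "MPL-2.0"}
results = {pkg: outbound_check("MIT", lic) for pkg, lic in embedded.items()}
```

One "incompatible" result is enough to block the release under the chosen license until the dependency is replaced or removed, or the outbound license changes.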

### Step 7: Assemble the memo

Prepend the work-product header from `~/.claude/plugins/config/claude-for-legal/ip-legal/CLAUDE.md` → `## Outputs` (differs by user role — see `## Who's using this`).

This memo and any dependency list reviewed may be privileged, confidential, or both. The output inherits that status from the source. Distribute only within the privilege circle; strip the work-product header before any external delivery (including before attaching the memo to an engineering ticket outside the privilege circle).

> **No silent supplement.** If a research query to the configured legal research tool returns few or no results for a rule the memo needs (enforceability of AGPL's network trigger in a given jurisdiction, scope of GPL-3.0's patent grant, latest license text for a recently-relicensed package), report what was found and stop. Do NOT fill the gap from web search or model knowledge without asking. Say: "The search returned [N] results from [tool]. Coverage appears thin for [rule / license / jurisdiction]. Options: (1) broaden the search query, (2) try a different research tool, (3) search the web — results will be tagged `[web search — verify]` and should be checked against a primary source before relying, or (4) flag as unverified and stop. Which would you like?" A lawyer decides whether to accept lower-confidence sources.
>
> **Source attribution.** Where the memo cites a license text, a court decision interpreting a license, or guidance from a steward (FSF, OSI, SPDX, SFLC), tag the citation: `[OSI]`, `[SPDX]`, `[FSF]`, `[SFC/SFLC]`, `[Westlaw]`, or the MCP tool name for citations retrieved from a connector; `[web search — verify]` for web-search citations; `[model knowledge — verify]` for citations recalled from training data; `[user provided]` for license text read directly from the repo. Citations tagged `verify` carry higher fabrication risk. Never strip or collapse the tags.

```markdown
[WORK-PRODUCT HEADER — per plugin config ## Outputs]

# OSS Review: [Project / Dependency List / Package]

**Reviewed:** [date]
**Scope:** [Dependency list / Single library / Outbound code]
**Deployment model:** [SaaS / Binary / Internal / Embedded]

---

## Bottom line

[Two sentences. Can this ship? What has to happen first?]

**Packages reviewed:** [N]
**By classification:** [N permissive, N weak copyleft, N strong copyleft, N public domain, N non-OSI, N unknown]
**Issues:** [N]🔴 [N]🟠 [N]🟡 [N]🟢

**Approval needed from:** [name, per practice profile]

---

## Top-of-memo flags

[License-unknown list, license-conflict list, non-OSI-posing-as-OSS list, incompatible combinations]

---

## By package

[Blocks from Step 4, grouped by severity]

---

## Jurisdiction note

OSS license enforceability varies — AGPL's network trigger has not been broadly tested in court; GPL-3.0's patent clause reads differently under US vs. EU patent law; dedications to public domain are not universally recognized. State the governing-law choice for any downstream distribution (e.g., vendor agreements incorporating the code) and flag jurisdictions the practice profile marks as escalate.

---

## Outbound check (if applicable)

[From Step 6]

---

## Approval routing

[From practice profile — who approves, what triggers automatic escalation]
```
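
The three count lines under "Bottom line" can be derived from the per-package blocks so the totals stay consistent with them. A minimal sketch, assuming each finding is a `(classification, severity)` pair; the `rollup` helper and that input shape are hypothetical.

```python
from collections import Counter

BUCKETS = ["permissive", "weak copyleft", "strong copyleft",
           "public domain", "non-OSI", "unknown"]
LEVELS = {"Critical": "🔴", "High": "🟠", "Medium": "🟡", "Low": "🟢"}


def rollup(findings):
    """Hypothetical helper: build the memo's three count lines."""
    # Unrecognized classifications are counted as unknown.
    by_bucket = Counter(b if b in BUCKETS else "unknown" for b, _ in findings)
    by_level = Counter(level for _, level in findings)
    unrated = set(by_level) - set(LEVELS)
    if unrated:
        # Fail loudly rather than drop a package from the issue counts.
        raise ValueError(f"unrated findings: {sorted(unrated)}")
    return [
        f"**Packages reviewed:** {len(findings)}",
        "**By classification:** "
        + ", ".join(f"{by_bucket[b]} {b}" for b in BUCKETS),
        "**Issues:** "
        + " ".join(f"{by_level[name]}{icon}" for name, icon in LEVELS.items()),
    ]


lines = rollup([("permissive", "Low"), ("permissive", "Medium"),
                ("strong copyleft", "Critical"), ("custom", "High")])
```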

## Decision posture

When a license cannot be confidently classified, flag it as **"needs review"**; do not call it permissive. Under-classifying license risk is a one-way door: a ship decision made on a permissive-by-default assumption can become a source-disclosure obligation or an injunction months later. Over-flagging is a two-way door: the attorney narrows the list in review.

Likewise, when the copyleft-trigger analysis turns on a contested question (AGPL's "interacts over a network," GPL-3.0's "conveying," the scope of LGPL linking), flag for attorney review and surface the factors cutting both ways.

## Quality checks before delivering

- [ ] Practice profile and any OSS policy were loaded
- [ ] Deployment model was established before classifying obligations
- [ ] Every dependency has a classification, including transitives where available
- [ ] License-unknown packages are flagged, not defaulted to permissive
- [ ] License text was read (not just metadata) for any copyleft or non-OSI finding
- [ ] Source tags applied to citations; no stripped `verify` tags
- [ ] Approver named per practice profile
- [ ] Output marked with the work-product header

## Close with the next-steps decision tree

End with the next-steps decision tree per CLAUDE.md `## Outputs`. Customize the options to what this skill just produced — the five default branches (draft the X, escalate, get more facts, watch and wait, something else) are a starting point, not a lock-in. The tree is the output; the lawyer picks.

If the scan surfaced more than ~10 packages, or any time the user asks: offer the dashboard (see CLAUDE.md `## Outputs → Dashboard offer for data-heavy outputs`). Shape the offer to what's useful here — counts by license family (permissive / weak copyleft / strong copyleft / AGPL / proprietary / unknown), risk distribution, and a table of findings with severity and package version.

