---
name: portfolio
description: >
  Track the IP portfolio — registrations, renewals, maintenance fees, and use
  declarations. Use when checking what's renewing, adding or updating an
  asset, recording a maintenance filing, or auditing the register for gaps,
  lapses, and use-in-commerce questions. Receives handoffs from prosecution
  and clearance work.
argument-hint: "[--report [--days N] | --add | --update | --audit | --rebuild]"
---

# /portfolio

Surfaces what's renewing, adds assets, records filings, and audits the register.

## Instructions

1. **Follow the workflow below** and read
   `~/.claude/plugins/config/claude-for-legal/ip-legal/portfolio.yaml`.

2. **Default (no args):** equivalent to `--report` — show deadlines in the
   next 90 days grouped by urgency (🔴 lapsed/grace, ⏰ due within window,
   🟡 upcoming, 🌐 agent-managed, ❓ unknown).

3. **`--report [--days N]`:** Mode 2. Change the window with `--days`
   (30 / 60 / 90 / 180 typical). Always prepend the work-product header
   per CLAUDE.md → Outputs. Always close with the verification caveat.

4. **`--add`:** Mode 3. Walk through a new asset interactively — type,
   jurisdiction, number, dates, owner, business owner. Capture a custom
   rule if the jurisdiction isn't built in.

5. **`--update`:** Mode 4. Record that a maintenance filing or fee payment
   was made, sync with the IP management system, or change an asset's
   status. Enforce the consequential-action gate before setting any
   deadline to `filed`.

6. **`--audit`:** Mode 5. Broader health check — deadline hygiene,
   registration gaps, use-in-commerce questions on §8-approaching marks,
   owner inconsistencies, expiration horizon, unwatched marks.

7. **If the register is empty and an IP management system is connected:**
   Offer Mode 1 — pull the portfolio from the system of record and
   initialise the register.

8. **Guardrail reminder:** Computed deadlines are reference only. Every
   output closes with a line telling the user to verify against USPTO
   TSDR, WIPO, or the relevant registry before filing or paying. A
   docketed-but-wrong deadline creates false confidence; do not let the
   user treat this register as the system of record unless it is synced
   with the IP management system.

## Examples

```
/ip-legal:portfolio
```

```
/ip-legal:portfolio --report --days 180
```

```
/ip-legal:portfolio --add
```

```
/ip-legal:portfolio --update
```

```
/ip-legal:portfolio --audit
```

---

## Works better connected

This skill tracks deadlines from what you tell it. It works much better
connected to:

- **An IP management system (IPMS) via MCP** — Anaqua, Clarivate IPfolio,
  AppColl, Patrix, Alt Legal, FoundationIP. A connected IPMS gives you the
  full docket, maintenance fee schedules, and incoming correspondence in one
  place, so the register is not limited to whatever the lawyer remembers to
  paste. Ask your IPMS vendor whether it has an MCP connector, or see
  `CONNECTORS.md` at the repo root for how to get one added.
- **USPTO directly via customer number** — pulls status, deadlines, and
  correspondence for your whole portfolio rather than one application at a
  time. Not currently available as an MCP; on the wish list in
  `CONNECTORS.md`.

Without either, paste your docket or upload a spreadsheet and I'll track from
there.

## Purpose

A trademark registration that isn't renewed on time can be cancelled. A patent
whose maintenance fee goes unpaid lapses. A domain that expires can be sniped
within the hour. All of this is avoidable, and all of it depends on one thing:
the right deadline is on someone's calendar, tied to the right registration
number, in the right jurisdiction.

This skill maintains that calendar.

## Important: deadline reference caveat

> The deadline rules this skill applies reflect publicly available requirements
> as of the skill's build date. IP office requirements, grace periods, fee
> structures, and maintenance schedules change. **Always confirm computed
> deadlines against the USPTO TSDR / Patent Center, WIPO Madrid Monitor /
> Patentscope, EUIPO eSearch, UKIPO online records, or the relevant national
> registry before acting.** If you use Anaqua, CPA Global, Clarivate, Alt Legal,
> or another IP management system, its docket is authoritative for your
> assets; use this tracker to organise and surface that data, not to replace
> it.
>
> A docketed-but-wrong deadline is worse than an undocketed one: it creates
> false confidence. "No deadline soon" outputs especially deserve a second
> look before you rely on them.

## Jurisdiction and type assumptions

Maintenance mechanics vary by jurisdiction and asset type:

- **US trademarks:** §8 Declaration of Use between 5th and 6th anniversary of
  registration (or §71 for Madrid designations), then combined §8/§9 renewal
  at 10 years and every 10 years thereafter. §15 Incontestability available
  after 5 years of continuous use. 6-month grace period with surcharge for §8
  and §9; no grace for the underlying use itself.
- **Madrid International trademarks:** 10-year registration term renewable at
  WIPO; individual designated countries may have local use or declaration
  requirements (e.g., US §71).
- **EUIPO trademarks:** 10-year renewal; 6-month grace with surcharge.
- **US utility patents:** Maintenance fees due at 3.5, 7.5, and 11.5 years
  from grant. 6-month grace window with surcharge; after that the patent
  expires, and it may be reinstated by petition if the delay was
  unintentional.
- **US design patents:** No maintenance fees — 15-year term from grant for
  applications filed on or after May 13, 2015 (14 years if earlier). No action
  required mid-term.
- **EPO / national patents:** Annuities typically due annually from filing or
  from national phase entry. National rules vary — confirm per jurisdiction.
- **US copyright:** No maintenance for works created 1978 or later.
  Pre-1978 works may have had renewal obligations; flag for attorney review
  if the asset pre-dates 1964 (rarely in scope for modern portfolios).
- **Domains:** Annual or multi-year renewal per registrar; typical 30-day
  grace then redemption period (~30 days at high fee) then drop.
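
The US trademark and patent rules above reduce to month arithmetic from a
single anchor date. A minimal sketch, assuming hypothetical function names and
assuming a date that falls past the end of a shorter month clamps to that
month's last day. It does not roll weekend or holiday dates forward, so its
output is reference only.

```python
import calendar
from datetime import date


def add_months(start: date, months: int) -> date:
    """Shift by whole months (assumption: clamp to the end of a shorter month)."""
    year, month_index = divmod(start.year * 12 + start.month - 1 + months, 12)
    month = month_index + 1
    return date(year, month, min(start.day, calendar.monthrange(year, month)[1]))


def make_deadline(kind: str, anchor: date, months: int) -> dict:
    """Build one entry with a due date and the end of the 6-month grace period."""
    return {
        "type": kind,
        "due_date": add_months(anchor, months),
        "grace_end": add_months(anchor, months + 6),
    }


def us_trademark_deadlines(registration_date: date) -> list:
    """§8 is due by the 6th anniversary, the first §8/§9 by the 10th."""
    return [
        make_deadline("§8 Declaration of Use", registration_date, 6 * 12),
        make_deadline("§8/§9 renewal", registration_date, 10 * 12),
    ]


def us_utility_patent_deadlines(grant_date: date) -> list:
    """Fees fall at 42, 90, and 138 months (3.5, 7.5, 11.5 years) from grant."""
    return [
        make_deadline(f"{months / 12:g}-year maintenance fee", grant_date, months)
        for months in (42, 90, 138)
    ]


def us_design_patent_expiry(filing_date: date, grant_date: date) -> date:
    """The filing date picks the term length; the term runs from grant."""
    years = 15 if filing_date >= date(2015, 5, 13) else 14
    return add_months(grant_date, years * 12)
```

For a patent granted on 2021-01-05, the sketch puts the first fee at
2024-07-05 and the end of grace at 2025-01-05. That second date is a Sunday,
exactly the kind of result to confirm in Patent Center.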

If the portfolio includes assets in jurisdictions not listed above, capture
the maintenance mechanic in the register's `custom_rules` block; the report
then surfaces those assets as `agent_managed`. Confirm their status with the
foreign associate rather than computing a date from rules this skill doesn't
have built in.

---

## The register

Lives at `~/.claude/plugins/config/claude-for-legal/ip-legal/portfolio.yaml`.
Structure:

```yaml
# IP Portfolio Register
# Generated: [date]
# Last updated: [date]
# Disclaimer: computed deadlines are reference only — confirm with USPTO/WIPO/
# relevant registry or the IP management system of record before acting.

metadata:
  company: "[Company Name]"
  generated: "[date]"
  last_updated: "[date]"
  last_audit: "[date or null]"
  source_system: "[Anaqua / CPA Global / manual / none]"

custom_rules:   # non-built-in jurisdictions captured manually
  []

assets:
  - id: "TM-US-001"
    type: "trademark"                          # trademark / patent / copyright / design / domain
    jurisdiction: "US"
    mark_or_title: "[Mark or title]"
    owner: "[Record owner — registered entity name]"
    status: "registered"                       # pending / registered / granted / lapsed / abandoned / cancelled
    application_number: "[number or null]"
    registration_number: "[number or null]"
    classes: ["9", "42"]                       # Nice classes for TM; CPC/IPC for patents; null otherwise
    filing_date: "[YYYY-MM-DD or null]"
    registration_date: "[YYYY-MM-DD or null]"
    priority_date: "[YYYY-MM-DD or null]"
    grant_date: "[YYYY-MM-DD or null]"         # patents
    next_deadlines:                            # computed; refreshed on --report and --audit
      - type: "§8 Declaration of Use"
        due_date: "[YYYY-MM-DD]"
        grace_end: "[YYYY-MM-DD or null]"
        basis: "5th-6th anniversary of registration"
        action: "File §8 Declaration of Use (or excusable nonuse)"
        status: "upcoming"                     # upcoming / due_soon / overdue / grace / lapsed / filed
    use_in_commerce: true                      # TM only — drives §8 analysis
    agent_managed: false                       # true for foreign associate / outside counsel managed
    local_agent: null
    docket_id: "[IP-mgmt-system ID or null]"
    outside_counsel: "[firm or null]"
    business_owner: "[email or team]"
    notes: ""

  - id: "PAT-US-001"
    type: "patent"
    jurisdiction: "US"
    mark_or_title: "[Invention title]"
    owner: "[Owner]"
    status: "granted"
    application_number: "[number]"
    registration_number: "[patent number]"
    filing_date: "[YYYY-MM-DD]"
    grant_date: "[YYYY-MM-DD]"
    priority_date: "[YYYY-MM-DD or null]"
    expiration_date: "[YYYY-MM-DD]"            # 20 years from earliest non-provisional filing, before any term adjustment, extension, or terminal disclaimer
    next_deadlines:
      - type: "3.5-year maintenance fee"
        due_date: "[YYYY-MM-DD]"
        grace_end: "[YYYY-MM-DD]"
        basis: "3.5 years from grant"
        action: "Pay maintenance fee (small/micro entity if applicable)"
        status: "upcoming"
    claims_count: 20
    entity_size: "large"                       # large / small / micro (drives USPTO fees)
    docket_id: null
    outside_counsel: null
    business_owner: null
    notes: ""
```

Status values for `next_deadlines`:
- `upcoming` — more than 90 days out
- `due_soon` — due within 90 days, not yet filed
- `overdue` — past the primary due date, within grace window (if any)
- `grace` — in the grace period (explicit flag — carries surcharge)
- `lapsed` — past grace with no action; asset effectively lost unless revivable
- `filed` — action completed this cycle
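
The `overdue` and `grace` definitions both cover the days after the primary
due date, so a status refresh has to pick between them. A minimal sketch,
where `grace` is an explicit flag and `overdue` applies when that flag is not
set; the function name `deadline_status` is hypothetical.

```python
from datetime import date
from typing import Optional

DUE_SOON_DAYS = 90  # boundary between `due_soon` and `upcoming`


def deadline_status(
    due_date: date,
    grace_end: Optional[date],
    today: date,
    filed: bool = False,
    grace_flagged: bool = False,
) -> str:
    """Return one of the six status values for a single deadline."""
    if filed:
        return "filed"
    if today <= due_date:
        days_left = (due_date - today).days
        return "due_soon" if days_left <= DUE_SOON_DAYS else "upcoming"
    if grace_end is None:
        # Past the primary due date, with no grace window recorded.
        return "overdue"
    if today > grace_end:
        return "lapsed"
    return "grace" if grace_flagged else "overdue"
```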

---

## Mode 1: Initialise

Run when no register exists, or with `--rebuild`.

### Step 1: Determine the source

Read `~/.claude/plugins/config/claude-for-legal/ip-legal/CLAUDE.md`:
- **IP management system connected** (Anaqua, CPA Global, etc.): pull the portfolio via its integration. The IP system is the authoritative source; this register mirrors it and adds no deadlines the system doesn't already have.
- **No IP management system, but spreadsheet / export available:** ask the user to share the export. Import what's present; flag any asset missing a registration or grant date as `unknown` for deadline computation.
- **Nothing at hand:** walk through assets interactively — type, jurisdiction, number, key dates, owner.

### Step 2: For each asset, compute deadlines

Apply the rules under "Jurisdiction and type assumptions". Populate
`next_deadlines` with the two or three closest upcoming items. Deadlines
further out (10-year renewals decades away) are computed on demand during
reports rather than stored speculatively.

**For assets the skill cannot confidently schedule:**
- Unknown jurisdiction rules → add a stub under `custom_rules` and flag the
  asset `agent_managed: true` with a TODO to confirm with the foreign associate.
- Missing dates needed for computation (no grant date for a patent, no
  registration date for a TM) → set `next_deadlines` empty with a note in
  `notes`, and list the asset as `unknown` in the initialisation summary.
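
The two fallback cases can be checked before any date arithmetic runs. A
sketch, assuming each asset is a dict shaped like a register entry; `triage`,
the stub's keys, and the two-row `ANCHOR_FIELD` table are hypothetical, and a
real table would list every built-in jurisdiction and type.

```python
# Hypothetical table: (jurisdiction, type) -> date field the rule runs from.
ANCHOR_FIELD = {
    ("US", "trademark"): "registration_date",
    ("US", "patent"): "grant_date",
}


def add_note(asset: dict, text: str) -> None:
    """Append to `notes` without discarding what is already there."""
    asset["notes"] = f"{asset.get('notes') or ''} {text}".strip()


def triage(asset: dict, custom_rules: list) -> str:
    """Classify an asset as computable, agent_managed, or unknown."""
    key = (asset["jurisdiction"], asset["type"])
    field = ANCHOR_FIELD.get(key)
    if field is None:
        # Unknown rules: add one stub per jurisdiction/type pair (assumed shape).
        if not any((r["jurisdiction"], r["type"]) == key for r in custom_rules):
            custom_rules.append({"jurisdiction": key[0], "type": key[1]})
        asset["agent_managed"] = True
        add_note(asset, "TODO: confirm with the foreign associate.")
        return "agent_managed"
    if not asset.get(field):
        # Known rules but no anchor date: store no deadline rather than a guess.
        asset["next_deadlines"] = []
        add_note(asset, f"Missing {field}; cannot compute deadlines.")
        return "unknown"
    return "computable"
```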

### Step 3: Write the register

Generate `portfolio.yaml` at the config path. Show a summary:

```
Portfolio register initialised.

Assets: [N]
  Trademarks: [N]   ([N registered] / [N pending])
  Patents:    [N]   ([N granted] / [N pending])
  Copyrights: [N]
  Designs:    [N]
  Domains:    [N]

Deadlines computed: [N]
Agent-managed / jurisdiction TBC: [N] — confirm with foreign associates
Unknown (missing key dates): [N] — fill in before relying on reports

Run /ip-legal:portfolio --report to see what's due.
```

---

## Mode 2: Report

```
/ip-legal:portfolio --report [--days 30|60|90|180]
```

Default window: 90 days. Refresh computed deadlines for every asset before
producing the report — don't rely on stored dates alone.

Output (prepend work-product header per `~/.claude/plugins/config/claude-for-legal/ip-legal/CLAUDE.md` → Outputs):

```
IP PORTFOLIO DEADLINE REPORT — [date]
[Company Name] — window: next [N] days

🔴 LAPSED / IN GRACE ([N])
  [Asset ID] / [Jurisdiction] / [Type] / [Mark or title]
    [Action] — original due [date], grace ends [date]
    Status: [grace / lapsed]

⏰ DUE WITHIN [N] DAYS ([N])
  [Asset ID] / [Jurisdiction] / [Type] / [Mark or title]
    [Action] — due [date]
    Basis: [e.g., "5th-6th anniversary of registration"]
    [Agent: firm / docket: id — if present]

🟡 UPCOMING (next window beyond 30 days, within [N] days)
  [list]

🌐 AGENT-MANAGED ([N])
  [Asset ID] / [Jurisdiction] — managed by [local agent]; confirm directly
  [Asset ID] / [Jurisdiction] — no local agent recorded; add with --update

❓ UNKNOWN ([N])
  [Asset ID] — missing [field]; cannot compute deadline
  Confirm with [IP management system / USPTO TSDR / relevant registry] before relying on this report.

SUMMARY
  Total assets tracked: [N]
  Deadlines in window: [N]
  Last audit: [date]
```

Close the report with the caveat line: *"Computed from portfolio register. Verify each deadline against the USPTO/WIPO/registry of record before filing or paying."*
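
One way to sort refreshed deadlines into the report's five groups is sketched
here. ⏰ covers the next 30 days and 🟡 the rest of the window, unfiled
past-due deadlines go under 🔴, and an agent-managed asset goes under 🌐 to be
confirmed directly with the local agent. `group_report` and the group keys are
hypothetical names.

```python
from datetime import date


def group_report(assets: list, today: date, window: int = 90) -> dict:
    """Map each report group to a list of (asset id, deadline type) pairs."""
    names = ("lapsed_or_grace", "due", "upcoming", "agent_managed", "unknown")
    groups = {name: [] for name in names}
    for asset in assets:
        if asset.get("status") in ("abandoned", "cancelled"):
            continue  # skip closed assets
        if asset.get("agent_managed"):
            groups["agent_managed"].append((asset["id"], None))
            continue
        deadlines = asset.get("next_deadlines") or []
        if not deadlines:
            groups["unknown"].append((asset["id"], None))
            continue
        for item in deadlines:
            if item["status"] == "filed":
                continue
            days = (date.fromisoformat(item["due_date"]) - today).days
            if days < 0:
                name = "lapsed_or_grace"
            elif days <= min(30, window):
                name = "due"  # 30-day split between the groups
            elif days <= window:
                name = "upcoming"
            else:
                continue  # outside the report window
            groups[name].append((asset["id"], item["type"]))
    return groups
```

Assets with no maintenance events by rule, such as US design patents, would
need an exemption so they don't land under ❓.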

If the report lists more than ~10 assets, or any time the user asks: offer the dashboard (see CLAUDE.md `## Outputs → Dashboard offer for data-heavy outputs`). Shape the offer for this output — counts by registration status (live / in grace / lapsed / pending), a deadline timeline, and a sortable portfolio table with jurisdiction, type, and next-action date.

---

## Mode 3: Add

```
/ip-legal:portfolio --add
```

Interactive add of a single asset. Ask for:
1. Type (trademark / patent / copyright / design / domain)
2. Jurisdiction
3. Mark or title / invention name
4. Owner (record owner — matters for §8 filings and assignments)
5. Key dates (per type: filing, registration, grant, priority, expiration)
6. Number(s)
7. Classes / claims count
8. Source — is this being tracked in the IP management system under a docket ID?
9. Outside counsel / foreign associate, if any
10. Business owner (who does this matter to — product line, brand manager)

After capture:
- Compute next deadlines per the rules under "Jurisdiction and type assumptions".
- If jurisdiction rules aren't built in, walk through the `custom_rules` capture flow (see below).
- Append to `assets:` in `portfolio.yaml`.

### Custom rules capture

When a jurisdiction isn't in the built-in list:

> I don't have maintenance rules for [Jurisdiction] / [Asset type] built in.
> Let me capture them so we can track this going forward.
>
> 1. What maintenance events apply? (Renewal every N years? Annuities annually?
>    Declarations of use? Something else?)
> 2. What triggers the due date — filing date, registration date, grant date,
>    national phase entry, anniversary of something else?
> 3. Is there a grace period? At what cost?
> 4. Is there a foreign associate or local agent managing this?

Store under `custom_rules:` and apply to future assets in that jurisdiction.

---

## Mode 4: Update

```
/ip-legal:portfolio --update
```

### Consequential-action gate

**Before recording that a maintenance filing or fee payment was made:** Read
`## Who's using this` in `~/.claude/plugins/config/claude-for-legal/ip-legal/CLAUDE.md`. If the Role is **Non-lawyer**:

> Recording a §8 declaration, a §9 renewal, a patent maintenance fee payment,
> or an international annuity as "filed" has consequences. If the record is
> wrong — missed due date, wrong entity size, wrong specimen of use — the
> deadline doesn't move, and the asset can still lapse. Have you confirmed
> this with the attorney or foreign associate who actually made the filing
> (or with the USPTO TSDR / WIPO Madrid Monitor / relevant registry)? If yes,
> proceed. If no:
>
> - Do not record as filed yet.
> - Here is what to bring to the attorney: asset ID, jurisdiction, deadline
>   type, what the IP management system shows, what you believe was filed and
>   when, and the source of that belief.
>
> If you need to find a licensed attorney, solicitor, barrister, or other
> authorised legal professional in your jurisdiction, your professional
> regulator's referral service is the fastest starting point (state bar in the
> US, SRA/Bar Standards Board in England & Wales, Law Society in
> Scotland/NI/Ireland/Canada/Australia, or your jurisdiction's equivalent).

Do not set a deadline's `status` to `filed` past this gate without an
explicit yes. Status refresh, report generation, and upcoming-deadline
surfacing do not require the gate.
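
The gate amounts to one check in front of the write. A minimal sketch,
where the prompt fires for a **Non-lawyer** role and the write needs an
explicit yes; `record_filed` is a hypothetical name.

```python
from typing import Optional


def record_filed(
    deadline: dict, filed_date: str, role: str, answer: Optional[str] = None
) -> bool:
    """Set the deadline to `filed` only if the gate passes; report the outcome."""
    if role.startswith("Non-lawyer"):  # with or without attorney access
        # Silence, "probably", or "I think so" is not an explicit yes.
        if (answer or "").strip().lower() != "yes":
            return False  # the deadline is left untouched
    deadline["status"] = "filed"
    deadline["filed_date"] = filed_date
    return True
```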

### Sub-modes

**Manual update:** "We filed the §8 for TM-US-001 on March 4, specimen
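attached." Update the matching deadline (set `status: filed`, record
`filed_date`), then compute the next deadline in its lifecycle. After the
first §8, that's the combined §8/§9 renewal due at the 10th anniversary of
registration, not 10 years from the §8 filing.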
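
The renewal clock runs from the registration date, so the date the §8 was
filed plays no part in it. A minimal sketch with hypothetical function names,
assuming a February 29 registration maps to February 28 in non-leap years:

```python
from datetime import date


def anniversary(registration_date: date, years: int) -> date:
    """Return the Nth anniversary (assumption: Feb 29 falls back to Feb 28)."""
    target_year = registration_date.year + years
    try:
        return registration_date.replace(year=target_year)
    except ValueError:
        return registration_date.replace(year=target_year, day=28)


def next_renewal_due(registration_date: date, completed_due_date: date) -> date:
    """First 10-year anniversary after the deadline that was just completed."""
    years = 10
    while anniversary(registration_date, years) <= completed_due_date:
        years += 10
    return anniversary(registration_date, years)
```

The sketch keys on the completed deadline's `due_date` rather than
`filed_date`: a renewal filed early would otherwise return the same deadline
again. A mark registered on 2020-03-10 with its §8 due 2026-03-10 gets
2030-03-10 as the next date.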

**From IP management system sync:** If Anaqua / CPA Global / similar is
connected, pull the latest docket and reconcile. Flag mismatches between
the register and the system of record — the system of record wins; update
the register to match and surface anything the register had that the
system doesn't.
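
A sketch of that reconciliation, assuming the pulled docket has already been
mapped to register field names and keyed by `docket_id`. That shape and the
name `reconcile` are hypothetical; no vendor API is implied.

```python
def reconcile(assets: list, docket: dict) -> dict:
    """Overwrite register fields from the docket and report every difference."""
    mismatches, register_only = [], []
    for asset in assets:
        # Assumed shape: docket maps docket_id -> {register field: value}.
        record = docket.get(asset.get("docket_id"))
        if record is None:
            register_only.append(asset["id"])  # surfaced, never deleted
            continue
        for field, value in record.items():
            if asset.get(field) != value:
                mismatches.append((asset["id"], field, asset.get(field), value))
                asset[field] = value  # the system of record wins
    linked = {asset.get("docket_id") for asset in assets}
    return {
        "mismatches": mismatches,  # (id, field, old value, new value)
        "register_only": register_only,
        "system_only": sorted(set(docket) - linked),
    }
```

Keeping the old value in each mismatch lets the attorney see what was
overwritten.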

**Status change:** "Mark TM-US-004 as abandoned." Update `status`, clear
`next_deadlines`, note the date abandoned.

---

## Mode 5: Audit

```
/ip-legal:portfolio --audit
```

Broader health check beyond this month's deadlines:

**Deadline hygiene**
- Any deadlines in `grace` status right now? (Still fixable, but with a surcharge.)
- Any `lapsed` assets that aren't marked `abandoned` or `cancelled`? Either
  revive or update status.
- Any assets with no `next_deadlines` computed? Either missing data or a
  jurisdiction the skill doesn't know.

**Registration gaps**
- Trademark applications filed more than 18 months ago still `pending`?
  Flag for a status check at the office; an office action may need a response.
- Patent applications filed more than 4 years ago still `pending`? Flag for a
  prosecution check.

**Use-in-commerce (TM only)**
- §8 approaching on a mark flagged `use_in_commerce: false` or uncertain?
  The §8 requires use in commerce, so the mark needs either a use audit before
  filing or a declaration of excusable nonuse.

**Ownership hygiene**
- Any assets where the `owner` is not a currently active entity per the
  entity register (if available)? Flag — may need recordal of assignment.
- Owner name inconsistencies across assets (same entity, different name
  strings)? Surface for cleanup.

**Expiration horizon**
- Any patents expiring in the next 24 months? Even without a maintenance
  deadline, the business may want to know — product planning, continuation
  strategy, licensing window.

**Unwatched assets**
- Any registered marks not on the watch list in CLAUDE.md → Brand protection?
  Flag as a gap for the attorney to decide whether to add.
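
Three of these checks (registration gaps, expiration horizon, owner name
inconsistencies) need nothing beyond the register itself. A sketch with
hypothetical function names, assuming two owner strings name the same entity
when they match after case and punctuation are stripped:

```python
import re
from collections import defaultdict
from datetime import date

PENDING_LIMIT_MONTHS = {"trademark": 18, "patent": 48}
EXPIRY_HORIZON_MONTHS = 24


def more_than_months(start: date, end: date, months: int) -> bool:
    """True if `end` is strictly later than `start` plus `months` months."""
    limit = (start.year * 12 + start.month + months, start.day)
    return (end.year * 12 + end.month, end.day) > limit


def audit(assets: list, today: date) -> dict:
    """Collect stale applications, expiring patents, and owner name variants."""
    stale, expiring = [], []
    owners = defaultdict(set)
    for asset in assets:
        limit = PENDING_LIMIT_MONTHS.get(asset["type"])
        if asset["status"] == "pending" and limit and asset.get("filing_date"):
            if more_than_months(date.fromisoformat(asset["filing_date"]), today, limit):
                stale.append(asset["id"])
        if asset["type"] == "patent" and asset.get("expiration_date"):
            expires = date.fromisoformat(asset["expiration_date"])
            if expires >= today and not more_than_months(today, expires, EXPIRY_HORIZON_MONTHS):
                expiring.append(asset["id"])
        # Assumption: "Acme, Inc." and "ACME Inc" are the same entity.
        owners[re.sub(r"[^a-z0-9]", "", asset["owner"].lower())].add(asset["owner"])
    variants = [sorted(names) for names in owners.values() if len(names) > 1]
    return {"stale_pending": stale, "expiring": expiring, "owner_variants": variants}
```

The owner match is deliberately narrow: it misses "Inc." versus
"Incorporated", so an empty result is not proof of a clean register.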

Output format:

```
IP PORTFOLIO AUDIT — [date]

DEADLINE HYGIENE
  In grace: [N] — acting now avoids lapse
  Lapsed (not marked abandoned): [N] — confirm status
  Missing next-deadline computation: [N] — fill data or mark agent-managed

REGISTRATION GAPS
  TM applications pending >18 months: [list]
  Patent applications pending >4 years: [list]

USE IN COMMERCE (TM)
  §8 approaching on uncertain-use marks: [list]

OWNERSHIP
  Assets with unrecognised owner strings: [N]
  Owner name inconsistencies: [list]

EXPIRATION HORIZON (24 months)
  Patents expiring: [list]

BRAND WATCH
  Registered marks not on watch list: [list]

RECOMMENDED ACTIONS
  1. [highest priority]
  2. [etc.]
```

---

## Integration: ip-renewal-watcher agent

The `ip-renewal-watcher` agent in this plugin runs this skill on a schedule
(weekly by default) and posts the Mode 2 report to the channel named in
CLAUDE.md → Renewal alerts. If 🔴 items appear (grace / lapsed), the agent
posts them immediately regardless of schedule.
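
That posting rule could be sketched as follows. This is not the agent's own
code: `plan_posts` is a hypothetical name.

```python
from datetime import date
from typing import Optional


def plan_posts(
    today: date,
    last_report: Optional[date],
    red_ids: set,
    interval_days: int = 7,  # weekly by default
) -> dict:
    """Decide what to post on this run."""
    report_due = last_report is None or (today - last_report).days >= interval_days
    # Red items (grace / lapsed) bypass the schedule.
    return {"report": report_due, "alert": sorted(red_ids)}
```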

## Handoffs

- Receives: new asset records from prosecution skills (when an application
  is filed or a mark clears), from clearance skills (when a mark is adopted
  and a filing is queued), and from assignment recordals.
- Sends: "file §8 now" triggers to the attorney — this skill doesn't file
  anything; it tells the attorney the deadline and what to bring.

## What this skill does not do

- It does not file anything. Every action it surfaces is for the attorney
  or foreign associate to execute.
- It does not verify deadlines against the USPTO TSDR, WIPO, or any other
  registry. It computes them from the dates you give it. The register is
  a working copy; the registry is the source of truth.
- It does not decide whether to renew. Renewal is a business call: is the
  mark still in use, is the patent still valuable, does the domain still
  matter? This skill surfaces the deadline and the cost; the business and
  the attorney decide.
- It does not replace an IP management system for multi-hundred-asset
  portfolios. Anaqua, CPA Global, Clarivate, Alt Legal, and similar systems
  have direct registry feeds, deadline automation, and annuity payment
  services. This skill is best suited for smaller portfolios, or as a
  lightweight layer that surfaces what the system of record shows.
- It does not read office records to verify status. A §8 shown as "filed"
  here means someone told it so — not that the USPTO accepted it. Confirm
  acceptance through TSDR or the IP management system.
