---
name: takedown
description: >
  Draft a DMCA takedown notice, triage one you received, or draft a §512(g)
  counter-notice. Use when asserting copyright through a §512(c)(3) takedown
  with the fair-use and perjury gates, when an incoming takedown needs triage
  into comply / counter / engage / ignore options, or when drafting a
  §512(g)(3) counter-notice with the consent-to-federal-jurisdiction gate.
argument-hint: "<--send | --respond | --counter> [context or path to incoming notice]"
---

# /takedown

Three modes. Pick one:

- `/ip-legal:takedown --send` — draft a §512(c)(3) takedown notice. Fair-use gate (*Lenz*) + loud perjury / §512(f) gate before delivery.
- `/ip-legal:takedown --respond` — triage a takedown someone sent you. Options: comply / counter / engage / ignore.
- `/ip-legal:takedown --counter` — draft a §512(g)(3) counter-notice. Loud gate for the federal-jurisdiction admission and the perjury statement.

## Instructions

1. **Read the practice profile.** Load `~/.claude/plugins/config/claude-for-legal/ip-legal/CLAUDE.md`. If it contains `[PLACEHOLDER]` markers or does not exist, stop and say: "This plugin needs setup before it can give you useful output. Run `/ip-legal:cold-start-interview` — the takedown skill depends on your approval matrix and practice profile."

2. **Check matter workspaces.** Per `## Matter workspaces`: if `Enabled` is `✗`, skip. If enabled and there is no active matter, ask: "Which matter is this for? Run `/ip-legal:matter-workspace switch <slug>` or say `practice-level`."

3. **Dispatch on `$ARGUMENTS`:**
   - `--send` → run send mode (below). Walk identify-the-work, identify-the-infringing-material, fair-use gate (*Lenz*), good-faith belief, accuracy/authority, draft the §512(c)(3) notice, run the loud gate, write output.
   - `--respond` → run respond mode (below). Read the incoming notice, assess (license, fair use, defects, host §512(g) compliance, sender credibility), present the four options, recommend, write the triage memo.
   - `--counter` → run counter mode (below). Confirm the predicate (taken down in response to a §512 notice, good-faith belief of mistake/misidentification, ready for federal-jurisdiction admission, attorney in the loop), draft the §512(g)(3) counter-notice, run the loud gate, write output.
   - No flag → ask once: "Are we sending a DMCA takedown, triaging one we received, or drafting a counter-notice?"

4. **Respect the gates.** In `--send` and `--counter`, the loud gate runs before any final output is written. The fair-use gate in `--send` is separate and runs earlier; "debatable" or "likely" fair use stops the draft and routes to attorney review.

5. **Jurisdiction note.** DMCA §512 is US federal law. If the service provider, content, or infringer sits outside US jurisdiction, flag before drafting — you may need an EU DSA notice, UK OSA notice, or local-regime instrument instead of (or in addition to) a DMCA notice.

6. **Hand off where appropriate.** `--respond` with a counter-notice recommendation chains into `/ip-legal:takedown --counter` — but only after the triage memo has been reviewed and the decision to counter has been made deliberately.
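
Steps 1 and 3 above amount to a small router, sketched here to make the order of checks explicit. The function name `dispatch` and its `(action, detail)` return shape are hypothetical, and the sketch assumes the flag comes first in `$ARGUMENTS`, as the `argument-hint` suggests.

```python
from typing import Optional

MODES = {"--send": "send", "--respond": "respond", "--counter": "counter"}
ASK_MODE = (
    "Are we sending a DMCA takedown, triaging one we received, "
    "or drafting a counter-notice?"
)


def dispatch(profile: Optional[str], arguments: str) -> tuple[str, str]:
    """Hypothetical router returning (action, detail)."""
    # Step 1: a missing or unfinished practice profile stops everything.
    if profile is None or "[PLACEHOLDER]" in profile:
        return "stop", "/ip-legal:cold-start-interview"
    # Step 3. Assumption: the flag is the first token; the rest is context.
    flag, _, context = arguments.strip().partition(" ")
    if flag not in MODES:
        return "ask", ASK_MODE
    return MODES[flag], context.strip()
```

The profile check runs before the flag is read, so no mode can start without an approval matrix to route to.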

## Examples

```
/ip-legal:takedown --send
/ip-legal:takedown --respond ~/Downloads/youtube-takedown-notice.pdf
/ip-legal:takedown --counter
/ip-legal:takedown
```

## Notes

- The outgoing notice and counter-notice do not carry the work-product header. Internal drafts, fair-use analyses, and triage memos do.
- §512(c)(3) and §512(g)(3) are element-by-element statutes — every required element must be present or the notice is defective.
- Counter-notices consent to federal court jurisdiction in the claimant's district (or a designated district for non-US subscribers). This is not a formality.
- Non-lawyer users get a one-page brief for the attorney conversation before the gate clears — particularly important for counter-notices, which are the step before litigation.

---

## Purpose

The DMCA §512 notice-and-takedown system is fast, cheap, and consequential in equal measure. A takedown carries a statement under penalty of perjury and gets content pulled with no judicial review. A counter-notice carries its own sworn statement, consents to federal jurisdiction, and puts the content back unless the sender sues. Both decisions can become litigation. This skill handles all three moves (send, respond, counter) with the guardrails each warrants.

Three modes:

- `--send` — draft a §512(c)(3) takedown notice
- `--respond` — triage a takedown someone sent you; produce options
- `--counter` — draft a §512(g)(3) counter-notice

If the user does not pass a flag, ask once: "Are we sending a DMCA takedown, triaging one we received, or drafting a counter-notice?"

> **External deliverables (send and counter modes):** the outgoing notice/counter-notice goes to the service provider's designated agent. Do NOT include the `PRIVILEGED & CONFIDENTIAL — ATTORNEY WORK PRODUCT` header on the outgoing document. The notice itself is not privileged — it's a statement made in a statutory process. Internal drafts, pre-send briefs, fair-use analyses, and triage memos keep the header per plugin config `## Outputs`.
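
A minimal sketch of that header rule, assuming the header text is read from `## Outputs` and passed in. The helper `apply_header` and the document-kind labels are hypothetical.

```python
# Hypothetical labels for the two documents that leave the privilege circle.
EXTERNAL_KINDS = {"notice", "counter-notice"}


def apply_header(kind: str, body: str, header: str) -> str:
    """Prepend the work-product header to internal documents only."""
    if kind in EXTERNAL_KINDS:
        # Catch a header carried over from an internal draft.
        if header in body:
            raise ValueError(f"outgoing {kind} still contains the header")
        return body
    # Assumption: any kind not known to be external is treated as internal.
    return f"{header}\n\n{body}"
```

Defaulting unknown kinds to "internal" means a mislabeled memo keeps its header rather than losing it.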

## Jurisdiction assumption

DMCA §512 is **US federal law**. It runs against service providers subject to US jurisdiction. Other jurisdictions have their own notice-and-action regimes — EU Digital Services Act Art. 16, UK Online Safety Act, India IT Rules 2021, etc. — that differ materially in required elements, counter-notice mechanics, and liability for misuse. If the service provider, content, or infringer sits outside US jurisdiction, flag it — a US DMCA notice may be the wrong instrument, or may need to be paired with a local regime's notice. Copyright subsistence itself is Berne-multilateral, but enforcement mechanics are jurisdiction-specific.

## Load context

- `~/.claude/plugins/config/claude-for-legal/ip-legal/CLAUDE.md` → `## IP practice profile` (copyright registrations if any), `## Enforcement posture` → `Approval matrix → DMCA takedown (ordinary)` row, `## Outputs` (work-product header, role), `## Who's using this` (role — lawyer vs. non-lawyer)
- **Matter context.** Check `## Matter workspaces` in the practice-level CLAUDE.md. If `Enabled` is `✗` (in-house default), skip matter machinery. If enabled and no active matter, ask: "Which matter? Run `/ip-legal:matter-workspace switch <slug>` or say `practice-level`." Write outputs to the active matter's folder at `~/.claude/plugins/config/claude-for-legal/ip-legal/matters/<matter-slug>/takedown/<slug>/` (or `takedown/<slug>/` at practice level). Never read another matter's files unless `Cross-matter context` is `on`.
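
The matter-context rule can be sketched as a path resolver. `output_dir` is a hypothetical name.

```python
from pathlib import Path
from typing import Optional

# Call .expanduser() on the result before writing to disk.
ROOT = Path("~/.claude/plugins/config/claude-for-legal/ip-legal")


def output_dir(slug: str, enabled: bool, matter: Optional[str]) -> Optional[Path]:
    """Hypothetical resolver; None means 'ask which matter first'."""
    if not enabled or matter == "practice-level":
        # Practice-level output goes to takedown/<slug>/.
        return Path("takedown") / slug
    if matter is None:
        return None
    return ROOT / "matters" / matter / "takedown" / slug
```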

## Send mode — drafting a §512(c)(3) takedown notice

### Step 1: Identify the copyrighted work

> What is the copyrighted work?
>
> - **Title / description** — what is the work (software, image, text, video, audio)?
> - **Registration status** — US Copyright Office registration number and date (if any). Registration is NOT required to send a takedown, but it is required to file suit on a US work and its pre-infringement timing controls statutory damages and fees.
> - **Ownership** — do we own it outright, or hold an exclusive license with takedown authority? (Non-exclusive licensees typically cannot send takedowns on the licensor's work.)
> - **Prior licensing** — have we ever licensed this use, or a broader use that might cover it?

Ownership and authority are the first things §512(f) cases look at. Get them clearly on the record before drafting.

### Step 2: Identify the infringing material and its location

> Where is the infringing material?
>
> - **Platform / service provider** — YouTube, Twitter/X, GitHub, Reddit, Amazon, a web host, etc.
> - **URL(s)** — specific permalinks to the infringing material. One notice can cover multiple URLs if they're all from the same service.
> - **Description** — what is the infringing material and how does it infringe (verbatim copy, substantially similar, derivative)?
> - **Screenshots / evidence** — preserved with timestamp and URL visible

§512(c)(3) requires "information reasonably sufficient to permit the service provider to locate the material." URLs alone are usually enough; be precise.

### Step 3: Fair-use gate

Under *Lenz v. Universal Music Corp.*, 801 F.3d 1126 (9th Cir. 2015), a copyright holder must consider fair use before sending a takedown. This is not a judgment about fair use — it is a consideration step that the sender must take and can prove they took.

Ask:

> Before we draft the notice, walk through fair use. Under *Lenz*, you have to consider it before sending — even if the conclusion is "not fair use." The four factors:
>
> 1. **Purpose and character** — commercial? transformative? criticism, comment, news reporting, teaching, scholarship, research?
> 2. **Nature of the copyrighted work** — factual or creative? published or not?
> 3. **Amount and substantiality** — how much of the work is used? is it the heart of the work?
> 4. **Effect on the market** — does the use substitute for the original or harm a derivative market?
>
> Your read on each? And your conclusion — fair use unlikely, debatable, likely?

Record the answer in the notice file. If "debatable" or "likely," do not draft. Stop and route to attorney review: "Fair use is debatable/likely on these facts. Sending a takedown on a use that is protected by fair use is the exact §512(f) exposure the statute creates. Route this to counsel before any notice goes out."
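
A minimal sketch of the gate's control flow. The factor keys and `fair_use_gate` are hypothetical; the sketch only checks that each factor has a recorded read and routes on the user's stated conclusion. It does not weigh the factors.

```python
# Hypothetical keys for the four factors listed above.
FACTORS = ("purpose", "nature", "amount", "market")


def fair_use_gate(reads: dict[str, str], conclusion: str) -> str:
    """Route on the sender's own conclusion; never compute one."""
    # Assumption: a blank read means the factor was not considered.
    missing = [f for f in FACTORS if not reads.get(f, "").strip()]
    if missing:
        return "incomplete: " + ", ".join(missing)
    if conclusion == "unlikely":
        return "proceed"
    if conclusion in ("debatable", "likely"):
        return "attorney review"
    raise ValueError(f"unrecognized conclusion: {conclusion!r}")
```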

### Step 4: Good-faith belief

§512(c)(3)(A)(v) requires "a statement that the complaining party has a good faith belief that use of the material in the manner complained of is not authorized by the copyright owner, its agent, or the law."

The sender forms this belief on the record. Have they:

- Confirmed the work is theirs (or they have takedown authority via exclusive license)?
- Confirmed the use is not licensed (no prior deal, no implied license, no Creative Commons grant that would cover it)?
- Considered fair use (Step 3)?
- Reviewed the accused content directly (not just a report about it)?

If yes on all four, the good-faith belief is colorable. If no on any, pause.
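
The four-question check can be sketched as follows, assuming an unanswered question counts as a "no." The keys and the name `open_questions` are hypothetical.

```python
# Hypothetical keys for the four confirmations above.
CHECKS = {
    "ownership": "Confirm the work is ours or we hold takedown authority",
    "unlicensed": "Confirm no license or grant covers the use",
    "fair_use": "Complete the Step 3 fair-use gate",
    "reviewed": "Review the accused content directly",
}


def open_questions(answers: dict[str, bool]) -> list[str]:
    """Return the checks still open; an empty list means continue."""
    # Assumption: only an explicit True clears a check.
    return [todo for key, todo in CHECKS.items() if answers.get(key) is not True]
```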

### Step 5: Accuracy and agent authority

§512(c)(3)(A)(vi) requires "a statement that the information in the notification is accurate, and under penalty of perjury, that the complaining party is authorized to act on behalf of the owner of an exclusive right that is allegedly infringed."

This is the perjury statement. It applies to the accuracy of the identification and the authority — not to the fair-use determination itself, though §512(f) liability reaches both.

Confirm signer: who is sending this on behalf of whom, and do they have authority to do so?

### Step 6: Draft the notice

§512(c)(3)(A) elements — every one must be present:

1. **Signature** (physical or electronic) of the rights holder or authorized agent
2. **Identification of the copyrighted work** — "Copyrighted work: [title, description, registration no. if any]"
3. **Identification of the infringing material** with location information — "Infringing material: [URL(s), description, how it infringes]"
4. **Contact information** — address, phone, email of the complaining party or agent
5. **Good-faith belief statement** — verbatim, adapted: "I have a good faith belief that use of the copyrighted material described above is not authorized by the copyright owner, its agent, or the law."
6. **Accuracy and authority statement under penalty of perjury** — verbatim, adapted: "I swear, under penalty of perjury, that the information in this notification is accurate and that I am the copyright owner, or am authorized to act on behalf of the owner, of an exclusive right that is allegedly infringed."

Structure:

- Sender address block / date
- Recipient: designated DMCA agent at [service provider] (find via Copyright Office's DMCA Designated Agent Directory — `https://www.copyright.gov/dmca-directory/`)
- Re: Notice of Copyright Infringement pursuant to 17 U.S.C. §512(c)
- The six elements above, numbered or clearly set apart
- Signature line

Most service providers publish a preferred form or a web intake (YouTube Content ID / Copyright webform, Twitter / X copyright report, GitHub DMCA repo, etc.). The skill produces the notice content; the user submits through the provider's path. Note in the output which intake path is expected for the named service provider.
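
The elements and structure above can be sketched as a renderer that refuses to emit a notice with a blank field. `NoticeFacts`, its field names, and `render_notice` are hypothetical; the two fixed statements are the ones quoted in elements 5 and 6.

```python
from dataclasses import dataclass, fields

GOOD_FAITH = (
    "I have a good faith belief that use of the copyrighted material described "
    "above is not authorized by the copyright owner, its agent, or the law."
)
PERJURY = (
    "I swear, under penalty of perjury, that the information in this "
    "notification is accurate and that I am the copyright owner, or am "
    "authorized to act on behalf of the owner, of an exclusive right that is "
    "allegedly infringed."
)


@dataclass
class NoticeFacts:
    """Hypothetical container for the facts gathered in Steps 1, 2, and 5."""
    sender_block: str
    date: str
    provider: str
    work: str
    material: str
    contact: str
    signer: str


def render_notice(facts: NoticeFacts) -> str:
    """Return the notice text, or raise if any field is blank."""
    blank = [f.name for f in fields(facts) if not getattr(facts, f.name).strip()]
    if blank:
        raise ValueError("missing: " + ", ".join(blank))
    elements = [
        "Signature: see the signature line below",
        f"Copyrighted work: {facts.work}",
        f"Infringing material: {facts.material}",
        f"Contact information: {facts.contact}",
        GOOD_FAITH,
        PERJURY,
    ]
    numbered = [f"{i}. {text}" for i, text in enumerate(elements, start=1)]
    return "\n\n".join([
        f"{facts.sender_block}\n{facts.date}",
        f"To: Designated DMCA Agent, {facts.provider}",
        "Re: Notice of Copyright Infringement pursuant to 17 U.S.C. §512(c)",
        *numbered,
        # The line stays blank.
        f"Signature: ____________________ ({facts.signer})",
    ])
```

The draft never applies a signature itself.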

### Step 7: The loud gate before delivery

```
┌─────────────────────────────────────────────────────────────┐
│  BEFORE THIS TAKEDOWN GOES ANYWHERE                         │
├─────────────────────────────────────────────────────────────┤
│                                                             │
│  A DMCA takedown is a statement under penalty of perjury.   │
│  Signing and sending it is not a routine administrative     │
│  step — it is a sworn declaration with specific legal       │
│  consequences.                                              │
│                                                             │
│  • 17 U.S.C. §512(f) creates LIABILITY for knowing          │
│    material misrepresentations. People have been sued,      │
│    and have lost, for bad-faith takedowns — *Lenz v.        │
│    Universal*, 801 F.3d 1126 (9th Cir. 2015); *Online       │
│    Policy Group v. Diebold*, 337 F. Supp. 2d 1195 (N.D.     │
│    Cal. 2004); *Stephens v. Clash*, 796 F.3d 281 (3d        │
│    Cir. 2015).                                              │
│                                                             │
│  • The accuracy and authority statement is sworn under      │
│    penalty of perjury. That is a real statement, not a      │
│    formality.                                               │
│                                                             │
│  • Sending a takedown on material that is in fact           │
│    licensed, owned by someone else, or fair use is the      │
│    fact pattern §512(f) was written for.                    │
│                                                             │
│  Confirm before the notice leaves:                          │
│                                                             │
│    1. You own the copyright, or you hold an exclusive       │
│       license with takedown authority.                      │
│    2. The accused use is not authorized — you have          │
│       checked licenses, grants, and any prior consents.     │
│    3. You considered fair use per *Lenz* (see Step 3 of     │
│       this draft); your conclusion is on the record.        │
│    4. Whoever has authority to sign approves sending.       │
│                                                             │
│  Approver per your practice profile: [approver from         │
│  Enforcement posture → Approval matrix → DMCA takedown      │
│  (ordinary) row]                                            │
│                                                             │
│  Automatic escalations that apply here: [list any from      │
│  the practice profile that this matter triggers]            │
│                                                             │
└─────────────────────────────────────────────────────────────┘
```

If the user is a non-lawyer (per `## Who's using this`), add:

> A DMCA takedown is sworn under penalty of perjury and creates §512(f) exposure for bad-faith or overbroad use. Have you reviewed this with an attorney? If not, here's a brief to bring to them: [generate a short summary: work, ownership, accused use, licensing check, fair-use analysis, signer, service provider]. A few thousand dollars of attorney time now is materially cheaper than a §512(f) suit.
>
> If you need to find a licensed attorney, solicitor, barrister, or other authorised legal professional in your jurisdiction: your professional regulator's referral service (state bar in the US, SRA/Bar Standards Board in England & Wales, Law Society in Scotland/NI/Ireland/Canada/Australia, or your jurisdiction's equivalent); ABA IP section referral roster (US); law school IP clinics for individual creators and small businesses.

Do not write the final output without explicit engagement with the gate.

### Step 8: Output

**Primary:** `<matter-folder>/takedown/<slug>/notice-v<N>.md` (or .docx if the service provider accepts it — most accept pasted text or web-form submission). The notice content, ready to paste into the service provider's DMCA intake form or send to its designated agent.

**In-chat:** show the notice as plain text for review before writing. Iterate before committing to disk.
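
A sketch of the write step that enforces the gate and the in-chat review before picking the next `v<N>`. The helpers `next_version` and `write_final` are hypothetical, and numbering from the highest existing version is an assumption.

```python
import re
from pathlib import Path


def next_version(folder: Path, stem: str) -> int:
    """Assumption: N is one more than the highest existing version."""
    pattern = re.compile(rf"{re.escape(stem)}-v(\d+)\.md")
    matches = (pattern.fullmatch(p.name) for p in folder.glob(f"{stem}-v*.md"))
    return max((int(m.group(1)) for m in matches if m), default=0) + 1


def write_final(folder: Path, stem: str, text: str, *,
                gate_cleared: bool, reviewed_in_chat: bool) -> Path:
    """Hypothetical writer that refuses to run before both checkpoints."""
    if not (gate_cleared and reviewed_in_chat):
        raise PermissionError("gate and in-chat review come first")
    folder.mkdir(parents=True, exist_ok=True)
    path = folder / f"{stem}-v{next_version(folder, stem)}.md"
    # Mode "x" fails instead of overwriting an existing version.
    with path.open("x", encoding="utf-8") as fh:
        fh.write(text)
    return path
```

The same helper covers counter mode with `stem="counter-notice"`; the two version sequences stay independent.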

**Reviewer-facing closing note** (in the in-chat preview only):

> This is a draft DMCA notice for attorney review, not a notice ready to send. Sending it is a sworn statement with §512(f) exposure. A licensed attorney reviews, edits, and takes professional responsibility before submission. Do not send this unreviewed.

**Citation verification.** Any case or statutory citation included (for example, in internal memoranda around the notice) must be verified on a legal research tool. Source-tag each — `[Westlaw]`, `[CourtListener]`, `[user provided]`, `[model knowledge — verify]`, `[web search — verify]`. Citations tagged `verify` get checked first. No silent supplement from web or model knowledge if a configured research tool comes up thin — present options to the user.
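
One way to order that verification work, assuming each citation is held as a `(citation, tag)` pair. `verification_queue` is a hypothetical name.

```python
def verification_queue(cites: list[tuple[str, str]]) -> list[tuple[str, str]]:
    """Hypothetical ordering: tags ending in 'verify]' are checked first."""
    untagged = [cite for cite, tag in cites if not tag.strip()]
    if untagged:
        raise ValueError("untagged citations: " + ", ".join(untagged))
    # False sorts before True, and the sort is stable, so document order
    # is preserved within each group.
    return sorted(cites, key=lambda pair: not pair[1].endswith("verify]"))
```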

**Post-send record.** After submission, write `<matter-folder>/takedown/<slug>/submission.md`: service provider, designated agent used (address or web form URL), date submitted, confirmation ID if returned, URLs targeted, counter-notice watch date (generally 10–14 business days), legal hold refreshed.

## Respond mode — triaging a takedown you received

Your content was taken down. A service provider has notified you of a §512(c)(3) notice. You have options.

### Step 1: Read the notice you received

Extract:

- **Sender** — entity, signer, address, email
- **Service provider** — who notified you (the platform)
- **Claimed work** — what they say is theirs
- **Your content alleged to infringe** — URL(s) or identifiers as they named them
- **Date of takedown / notice**
- **Whether the notice appears to meet §512(c)(3) on its face** — flag missing elements; a defective notice is not a proper notice
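
The facial check can be sketched as a comparison against the six clauses of §512(c)(3)(A). `facial_check` and its output wording are hypothetical; whether an element is actually present is a human read, passed in as a set of clause numbers.

```python
# The six clauses of 17 U.S.C. §512(c)(3)(A), in statutory order.
ELEMENTS = {
    "i": "signature",
    "ii": "identification of the work",
    "iii": "identification and location of the material",
    "iv": "contact information",
    "v": "good-faith belief statement",
    "vi": "accuracy and authority statement",
}


def facial_check(found: set[str]) -> str:
    """Hypothetical helper producing the triage memo's yes/no field."""
    missing = [f"({k}) {name}" for k, name in ELEMENTS.items() if k not in found]
    return "yes" if not missing else "no; missing " + ", ".join(missing)
```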

### Step 2: Assess

- **Do we have a license?** Negotiated, implied, Creative Commons, prior settlement, assignment — anything that authorizes the use.
- **Is it fair use?** Walk the *Lenz* four factors. Be honest; this is for us, not the response.
- **Is the notice defective?** Missing any of the §512(c)(3)(A) elements, lacking the perjury statement, signed by someone without apparent authority? Defective notices are not properly compliant; the host may still act on them but the sender's §512(f) exposure rises and our leverage rises.
- **Did the host comply properly with §512(g)?** Were we given notice and an opportunity to counter? If the host acted without giving us the chance, that is a separate issue with the host (not the sender).
- **Is the sender a troll?** Repeat pattern of overbroad takedowns on this platform?

### Step 3: Options

Present 4 options with tradeoffs:

**A — Comply (let the takedown stand)**
- When: they're right, or the fight isn't worth it
- Tradeoff: content stays down; may affect SEO, accounts with strikes policies, livelihood for creators
- Next step: log the event, confirm no counter-notice deadline issues, move on

**B — Send a counter-notice** (§512(g)(3))
- When: we have a good-faith belief the material was misidentified or removed by mistake — often applies where the use is licensed, fair use, or the sender doesn't own the work
- Tradeoff: sworn under penalty of perjury, consents to federal court jurisdiction in the sender's district (or our own if outside the US and we designate), puts the decision in the sender's hands for 10–14 business days — if they sue, content stays down; if they don't, content is restored
- Next step: `/ip-legal:takedown --counter`

**C — Engage the sender directly**
- When: there's room for a business resolution (license, credit, takedown of a narrower portion)
- Tradeoff: the content stays down during the conversation; settlement-communication hygiene matters (FRE 408 or equivalent; protection comes from substance and context, not from labeling)
- Next step: outreach letter to the sender; do not send the counter-notice while discussions are live

**D — Ignore and let it stand; raise it elsewhere**
- When: the harm is small, we don't want the federal-jurisdiction admission, and we'd rather deal with the sender separately
- Tradeoff: content stays down; if the takedown itself was bad-faith, we may have §512(f) to assert on our own schedule — but that's its own fight

Recommend one with two sentences of rationale.

### Step 4: Write triage memo

Output: `<matter-folder>/takedown/inbound/<slug>/triage.md`.

```markdown
[WORK-PRODUCT HEADER — per plugin config ## Outputs]

> **Privilege inheritance.** This triage records our first-pass assessment of an adverse takedown. It is attorney-client and/or work-product material. Do not forward outside the privilege circle or attach to counter-notice submissions without scrubbing.

# DMCA Takedown Received — Triage

> **READ FOR TRIAGE, NOT OPINION.** Structured intake scan, not a legal merit opinion. Every authority flagged for SME verification; every merit call is counsel's.

**Slug:** [slug]
**Received:** [YYYY-MM-DD]
**Service provider:** [platform]
**Incoming file:** [path]

## The notice

**Sender:** [entity, signer, counsel if any]
**Claimed work:** [title, description, reg no. if provided]
**Our content targeted:** [URLs / identifiers]
**Date of takedown:** [YYYY-MM-DD]
**Notice meets §512(c)(3) on its face:** [yes / no — list any missing elements]

## Assessment

**License / authorization check:** [read]
**Fair use walkthrough (Lenz factors):** [read — each factor + conclusion; `[SME VERIFY]`]
**Notice defects:** [list or none]
**Host compliance with §512(g):** [were we given notice and opportunity]
**Sender credibility:** [troll / real claimant / repeat takedown pattern]

## Options

### A. Comply
### B. Counter-notice (§512(g)(3))
### C. Engage sender
### D. Ignore

**Recommendation:** [A/B/C/D] — [two sentences why] — `[SME VERIFY: counsel to confirm before executing]`

## Deadlines

- **Counter-notice watch window:** 10–14 business days after counter-notice is submitted — content stays down if sender files suit in that window
- **Sender's suit filing timing:** typically on our counter-notice clock, if we counter
- **Any contractual deadlines with the host:** [check]

## Immediate actions

- [ ] Legal hold issued on the accused work and our related content — [yes/no]
- [ ] Business impact assessed (revenue, account strikes, SEO) — [yes/no]
- [ ] Matter created in log — [yes/no/TBD]
- [ ] Counsel assigned — [who]
```

Close the in-chat presentation with:

> This is a triage memo, not advice. The assessments above are a first read from the four corners of the notice. An attorney evaluates before you counter-notice (which consents to federal jurisdiction) or decide not to respond.

## Counter mode — drafting a §512(g)(3) counter-notice

Counter-notices put content back up unless the original sender sues within 10–14 business days. They are the step before litigation.
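
A sketch for calendaring that window, which §512(g)(2)(C) measures from the host's receipt of the counter-notice. The counting convention is an assumption: day one is the first business day after receipt, and weekends plus a caller-supplied holiday set are skipped. Both function names are hypothetical, and the host's own count may differ.

```python
from datetime import date, timedelta


def add_business_days(start: date, n: int,
                      holidays: frozenset[date] = frozenset()) -> date:
    """Assumption: skip Saturdays, Sundays, and the listed holidays."""
    day = start
    while n > 0:
        day += timedelta(days=1)
        if day.weekday() < 5 and day not in holidays:  # Monday=0 .. Friday=4
            n -= 1
    return day


def restore_window(received: date,
                   holidays: frozenset[date] = frozenset()) -> tuple[date, date]:
    """Hypothetical helper: (earliest, latest) restoration dates."""
    return (add_business_days(received, 10, holidays),
            add_business_days(received, 14, holidays))


earliest, latest = restore_window(date(2024, 3, 4))  # a Monday
print(earliest, latest)  # 2024-03-18 2024-03-22
```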

### Step 1: Confirm the predicate

- The content was taken down in response to a §512 notice (not a terms-of-service action by the host).
- You have a good-faith belief the material was removed by mistake or misidentification — the statutory test.
- You are prepared to consent to federal court jurisdiction in the original sender's district (or designate if you are outside the US).
- The decision has been made deliberately — not in reaction, not without attorney input.

### Step 2: Draft per §512(g)(3)

§512(g)(3) elements — every one must be present:

1. **Signature** (physical or electronic) of the subscriber
2. **Identification of the material removed** and its location before removal (the URL where the content was)
3. **Statement under penalty of perjury that the subscriber has a good faith belief the material was removed or disabled as a result of mistake or misidentification** — verbatim, adapted
4. **Subscriber's name, address, telephone number** — and, critically, **consent to the jurisdiction of the federal district court** for the district where the subscriber's address is located (or, if outside the US, any district in which the service provider may be found), and acceptance of service of process from the person who provided notification or that person's agent

Structure:

- Subscriber address block / date
- Recipient: designated DMCA agent at the service provider (same agent that received the original takedown)
- Re: Counter-Notification pursuant to 17 U.S.C. §512(g)
- The four elements above, numbered or clearly set apart
- Signature line
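
Element 4 branches on the subscriber's address, which is easy to get backwards. A minimal sketch of the clause follows; `consent_clause` is hypothetical, and the first-person wording is an adaptation of §512(g)(3)(D) for counsel to review.

```python
def consent_clause(address_in_us: bool, provider: str) -> str:
    """Hypothetical drafter for the jurisdiction and service statement."""
    # The district follows the subscriber's address or the provider's
    # presence; the claimant's location is not an input.
    if address_in_us:
        district = "the judicial district in which my address is located"
    else:
        district = f"any judicial district in which {provider} may be found"
    return (
        f"I consent to the jurisdiction of the Federal District Court for "
        f"{district}, and I will accept service of process from the person "
        f"who provided the notification or an agent of that person."
    )
```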

### Step 3: The loud gate before delivery

```
┌─────────────────────────────────────────────────────────────┐
│  BEFORE THIS COUNTER-NOTICE GOES ANYWHERE                   │
├─────────────────────────────────────────────────────────────┤
│                                                             │
│  A DMCA counter-notice is a statement under penalty of      │
│  perjury AND consents to federal court jurisdiction. It     │
│  is the step before litigation.                             │
│                                                             │
│  • If the original claimant files suit within 10–14         │
│    business days after your counter-notice, the content     │
│    stays down pending the suit. 17 U.S.C. §512(g)(2)(C).    │
│                                                             │
│  • If they do not sue within the window, the host must      │
│    restore the content within 14 business days of your      │
│    counter-notice.                                          │
│                                                             │
│  • You are consenting to be sued in federal court in the    │
│    claimant's judicial district (or, if you are outside     │
│    the US, designating a district). This is a jurisdiction  │
│    admission you make by signing.                           │
│                                                             │
│  • The perjury statement is real. §512(f) liability runs    │
│    in both directions — senders and counter-senders.        │
│                                                             │
│  Confirm before the counter-notice leaves:                  │
│                                                             │
│    1. The material was removed in response to a §512        │
│       notice (not a TOS action).                            │
│    2. You have a good-faith belief the removal was a        │
│       mistake or misidentification — because the use is     │
│       licensed, fair use, not actually infringing, or the   │
│       sender doesn't own the work.                          │
│    3. You are prepared to be sued in federal court in the   │
│       claimant's district. Budget, counsel, and risk        │
│       tolerance are all set.                                │
│    4. An attorney has reviewed this before it is sent.      │
│                                                             │
│  Approver per your practice profile: [approver from         │
│  Enforcement posture → Approval matrix — counter-notices    │
│  generally route above the DMCA takedown (ordinary)         │
│  approver because of the federal-jurisdiction admission]    │
│                                                             │
└─────────────────────────────────────────────────────────────┘
```

If the user is a non-lawyer:

> A counter-notice consents to federal court jurisdiction and is sworn under penalty of perjury. Have you reviewed with a licensed attorney, solicitor, barrister, or other authorised legal professional in your jurisdiction? This is not the Claude-review layer; this is the step where you need licensed professional judgment. Brief for the conversation: [generate a 1-page summary]. Referral resources: your professional regulator's referral service (state bar in the US, SRA/Bar Standards Board in England & Wales, Law Society in Scotland/NI/Ireland/Canada/Australia, or your jurisdiction's equivalent); law school IP clinics; ABA IP section (US).

Do not write the final output without explicit engagement.

### Step 4: Output

**Primary:** `<matter-folder>/takedown/<slug>/counter-notice-v<N>.md` — the counter-notice content, ready to submit via the service provider's counter-notice intake.

**In-chat:** present as plain text for review before committing.

**Reviewer-facing closing note** (in-chat only):

> This is a draft counter-notice for attorney review, not a counter ready to send. Sending it is a sworn statement and consents to federal court jurisdiction in the claimant's district. A licensed attorney reviews before submission. Do not send this unreviewed.

**Post-submission record.** After submission, write `<matter-folder>/takedown/<slug>/counter-submission.md`: service provider, date submitted, confirmation ID, 10–14 business-day watch window end date calendared, watch for suit filing in the claimant's district, plan if content is restored, plan if suit is filed.

## Decision posture

Per `## Decision posture on subjective legal calls` in the practice profile: when uncertain whether the use is fair, whether we actually hold the rights in the work, or whether fair use defeats the claim on the receiving side, do not silently decide. Fair use is the paradigmatic uncertain call. Flag for attorney review; surface the factors. Sending a takedown or a counter-notice on an assumption is a one-way door.

## What this skill does not do

- **Submit the notice.** Drafting only. The user submits through the service provider's designated channel.
- **Pick a service provider's intake form for the user.** Notes which path is expected; does not auto-submit.
- **Decide fair use.** Walks the four factors; flags. An attorney decides whether to proceed.
- **Validate the sender's claim on the receive side.** Structured read; every authority flagged for SME verification.
- **Bypass the gate.** The gate runs every time in `--send` and `--counter` modes.
- **Invent citations.** Any cites included are source-tagged and flagged for verification; no silent supplement.
- **Handle non-US regimes.** DMCA is US-specific. For EU DSA, UK OSA, India IT Rules, and other regimes — flag and route.
